A CLAUDE.md that follows

Lesson 27 min

Here's a trap that catches almost everyone: your CLAUDE.md file keeps growing. You hit a problem, you add a rule. You hit another, you add another rule. Before long you've got one giant file, and Claude starts ignoring parts of it. That's not a bug in Claude. It's how the file works.

The key thing to understand is that CLAUDE.md is not enforced configuration. It's guidance. Every line competes with every other line for Claude's attention. The longer the file gets, the more it competes with itself, and the less reliably Claude follows any single rule. So the goal isn't to write down everything. The goal is to keep the file tight. The leaner the file, the more of it Claude actually follows.

First, ask if CLAUDE.md is even the right tool

Before you write a rule, ask whether it belongs in CLAUDE.md at all. Some rules are guidance, and some rules are hard lines that must never be crossed. Those are two different jobs.

Take a rule like "never push to main." If you put that in CLAUDE.md, you're hoping Claude reads it and respects it. Most of the time it will. But "most of the time" isn't good enough for something that dangerous. A hard rule like that belongs in a pre-tool-use (PreToolUse) hook instead.

The difference matters. A hook is code that runs before Claude takes an action, and it can actually block the action. So even if Claude does try to push to main, the hook stops it. That's real enforcement, not a polite request. Move your hard rules to hooks and let CLAUDE.md handle the softer conventions.
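Here's a minimal sketch of what that hook could look like. It assumes the hook receives the pending tool call as JSON on stdin (with tool_name and tool_input.command fields) and that exit code 2 blocks the call, so confirm both against the hooks reference for your version. The function names and the --hook flag are hypothetical, made up for this example.

```python
import json
import re
import sys


def pushes_to_main(command: str) -> bool:
    """Hypothetical helper: True if a `git push` names main as its target."""
    # Check each piece of a compound command such as "cd app && git push ...".
    for part in re.split(r"&&|\|\||[;|\n]", command):
        words = part.split()
        if words[:1] != ["git"] or "push" not in words:
            continue
        for arg in words[words.index("push") + 1:]:
            # A refspec looks like [+]src:dst; the destination is the last part.
            destination = arg.lstrip("+").split(":")[-1]
            if destination in ("main", "refs/heads/main"):
                return True
    return False


def check(event: dict) -> tuple[int, str]:
    """Return (exit code, message). Assumption: exit code 2 blocks the call."""
    if event.get("tool_name") != "Bash":  # assumed field name
        return 0, ""
    command = event.get("tool_input", {}).get("command", "")  # assumed fields
    if pushes_to_main(command):
        return 2, "Blocked: push to a feature branch, not main."
    return 0, ""


# --hook is this script's own hypothetical flag, not a Claude option.
if __name__ == "__main__" and "--hook" in sys.argv[1:]:
    code, message = check(json.load(sys.stdin))
    if message:
        print(message, file=sys.stderr)
    sys.exit(code)
```

You'd register the script as a pre-tool-use hook for shell commands in your settings. String matching has gaps: a bare "git push" while main is checked out slips past this version. For a rule this important, back the hook up with branch protection on the remote.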

The four locations

CLAUDE.md isn't just one file sitting in your project. It can live in four places, and Claude loads every one that exists at launch. They stack: each file is added to the others, and nothing gets dropped.

Here's what each one is for:

  • Managed policy: the org-level file your platform team controls. You can't exclude it, so org policy is always in play.
  • User: your personal preferences, which follow you across every project on your machine.
  • Project: the file shared with your team, checked into the repo.
  • Local: your personal notes for this one repository only, ignored by git.

That last one, local, is easy to overlook but really handy. Say you're refactoring on your own branch and you want Claude to keep some architectural decisions in mind while you work. Those notes don't belong in the shared project file, where they'd affect your whole team. They go in local, where they're just yours for this repo.
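If "stacking" feels abstract, here's a rough model of it. This isn't Claude's actual loader. The stack function is hypothetical, and the file paths and the broad-to-narrow order are assumptions for illustration. The point is that the files get joined, and none of them replaces another.

```python
import tempfile
from pathlib import Path


def stack(managed: Path, home: Path, repo: Path) -> str:
    """Hypothetical model: join every layer that exists, dropping none."""
    layers = [
        managed,                          # managed policy (path passed in)
        home / ".claude" / "CLAUDE.md",   # user (assumed path)
        repo / "CLAUDE.md",               # project (assumed path)
        repo / "CLAUDE.local.md",         # local (assumed path)
    ]
    return "\n".join(
        path.read_text(encoding="utf-8") for path in layers if path.is_file()
    )


# Build one throwaway file per layer, then stack them.
with tempfile.TemporaryDirectory() as tmp:
    root = Path(tmp)
    managed, home, repo = root / "managed.md", root / "home", root / "repo"
    (home / ".claude").mkdir(parents=True)
    repo.mkdir()
    managed.write_text("org rule", encoding="utf-8")
    (home / ".claude" / "CLAUDE.md").write_text("user rule", encoding="utf-8")
    (repo / "CLAUDE.md").write_text("team rule", encoding="utf-8")
    (repo / "CLAUDE.local.md").write_text("my branch notes", encoding="utf-8")
    context = stack(managed, home, repo)

print(context.splitlines())
# ['org rule', 'user rule', 'team rule', 'my branch notes']
```

Because all four end up in the same context, a bloated user file competes with your project rules just as much as a bloated project file does.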

Split up a big file with imports

When your project file starts getting long, you can break it into pieces using the @path/to/file import syntax. Instead of one wall of text, you point to other files:

@.claude/conventions/code-style.md
@.claude/conventions/testing.md
@.claude/conventions/workflow.md

This is great for organizing. But know exactly what it buys you, because it's easy to get the wrong idea. When Claude launches, it expands those imported files inline, right where you referenced them. So imports help you keep things tidy, but everything still loads up front. They do not reduce the amount of context Claude has to read. Use imports to organize, not to shrink the load.
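A small sketch makes the point concrete. It's a simplified model of inline expansion, not Claude's real import logic: the expand function and the file contents are hypothetical.

```python
import re

# Hypothetical repo contents, standing in for files on disk.
FILES = {
    "CLAUDE.md": (
        "# Project\n"
        "@.claude/conventions/code-style.md\n"
        "@.claude/conventions/testing.md"
    ),
    ".claude/conventions/code-style.md": "Use named exports, not default exports.",
    ".claude/conventions/testing.md": "Run the tests before committing.",
}

# Matches the @path lines in the sample file above.
IMPORT_LINE = re.compile(r"^@(\S+)$", re.MULTILINE)


def expand(path: str) -> str:
    """Replace each import line with that file's text (no cycle check)."""
    return IMPORT_LINE.sub(lambda match: expand(match.group(1)), FILES[path])


# The same rules written as one file with no imports.
single_file = (
    "# Project\n"
    "Use named exports, not default exports.\n"
    "Run the tests before committing."
)

loaded = expand("CLAUDE.md")
print(loaded == single_file)  # True
```

Three files on disk, but after expansion it's the same text you'd have had in one.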

Phrasing is what makes rules stick

Once you've decided a rule belongs in CLAUDE.md, whether Claude actually follows it depends largely on how you phrase it. Most rules fail because they're vague. Here's how to fix that.

Be specific and checkable

Don't write "follow best practices." Do you even know exactly what that means? If you can't check whether it was followed, neither can Claude. Compare these two:

  • Vague: "Follow best practices for API routes."
  • Specific: "Put new API routes in src/api/handlers, one per file."

The second one is explicit. You can look at the result and immediately tell if it was done right. That's the bar every rule should clear.
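One way to test a rule against that bar is to ask whether you could write a script for it. Here's a sketch for the specific rule. The violations function and the sample files are hypothetical, and it assumes routes are declared with calls like router.get(...), which may not match your framework.

```python
import re
from pathlib import PurePosixPath

HANDLER_DIR = PurePosixPath("src/api/handlers")
# Assumption: a route is declared as router.<method>(...).
ROUTE = re.compile(r"\brouter\.(?:get|post|put|patch|delete)\(")


def violations(files: dict[str, str]) -> list[str]:
    """Check 'routes go in src/api/handlers, one per file' on path -> source."""
    problems = []
    for name, source in files.items():
        count = len(ROUTE.findall(source))
        if count == 0:
            continue  # not a route file, so the rule doesn't apply
        if HANDLER_DIR not in PurePosixPath(name).parents:
            problems.append(f"{name}: route outside {HANDLER_DIR}")
        if count > 1:
            problems.append(f"{name}: {count} routes in one file")
    return problems


# Hypothetical files: one compliant, two that break the rule.
sample = {
    "src/api/handlers/users.ts": 'router.get("/users", list);',
    "src/api/handlers/orders.ts": 'router.get("/o", a); router.post("/o", b);',
    "src/server.ts": 'router.get("/health", ok);',
}
for problem in violations(sample):
    print(problem)
```

Now try writing the same script for "follow best practices." There's nothing to put in the function body, and that's how you know the rule is too vague.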

Name the replacement, don't just ban something

When you tell Claude not to do something, say what to do instead. Otherwise you've left the door open.

  • Leaves it open: "Don't use default exports." Okay, but then what?
  • Closes it: "Use named exports, not default exports."

The second version names the replacement, so there's nothing left to misinterpret.
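You can scan your own file for bans that leave the door open. This is a rough keyword heuristic, and both word lists and the leaves_it_open function are assumptions for illustration, so treat a hit as a prompt to reread the rule, not a verdict.

```python
import re

# Assumed word lists; adjust them to how your team writes rules.
BAN = re.compile(r"(?:don't|do not|never|avoid)\b", re.IGNORECASE)
REPLACEMENT = re.compile(r"\b(?:instead|prefer|rather)\b", re.IGNORECASE)


def leaves_it_open(rule: str) -> bool:
    """Hypothetical check: starts with a ban but names no alternative."""
    text = rule.lstrip("-* ")  # ignore a leading bullet marker
    return bool(BAN.match(text)) and not REPLACEMENT.search(text)


print(leaves_it_open("Don't use default exports."))               # True
print(leaves_it_open("Use named exports, not default exports."))  # False
```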

Word it plainly instead of shouting

Words like "IMPORTANT" and "YOU MUST" rarely rescue a rule Claude keeps missing. Current models follow a plainly worded line, and piling on emphasis mostly makes Claude over-apply the rule. If a rule can't bend, make it a hook. If it's getting lost, make the file shorter.
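To find the shouting already in your file, a quick scan is enough. In this sketch, the shouted_lines function and the sample text are hypothetical, and every word beyond "IMPORTANT" and "YOU MUST" is an assumed addition.

```python
import re

# Case-sensitive on purpose. CRITICAL, NEVER, and ALWAYS are assumed additions.
SHOUTING = re.compile(r"\b(?:IMPORTANT|YOU MUST|CRITICAL|NEVER|ALWAYS)\b")


def shouted_lines(text: str) -> list[tuple[int, str]]:
    """Hypothetical helper: return (line number, line) for each emphasized rule."""
    return [
        (number, line)
        for number, line in enumerate(text.splitlines(), start=1)
        if SHOUTING.search(line)
    ]


sample = "Use named exports, not default exports.\nIMPORTANT: NEVER push to main."
print(shouted_lines(sample))  # [(2, 'IMPORTANT: NEVER push to main.')]
```

For each hit, either move the rule to a hook or reword it plainly.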

Keep the file under revision

Your CLAUDE.md file is never finished. Treat it like living code that keeps getting edited.

When Claude does the wrong thing, don't just sigh and fix it by hand. Treat it as a bug report against your CLAUDE.md file. You can even tell Claude directly: "add that to the CLAUDE.md file," and it'll write the rule for you. That way the file gets better every time something goes wrong.

The bottom line

Treat your CLAUDE.md like production code. If you can't justify a line, delete it. To keep the file lean and followable:

  1. Move hard rules to hooks, where they're actually enforced.
  2. Organize long files with imports (just remember they don't reduce context).
  3. Make every rule specific and checkable, and name the replacement.
  4. Word rules plainly instead of adding emphasis.
  5. Keep revising the file whenever Claude gets something wrong.

The whole idea is simple. The leaner the file, the more of it Claude follows.