Claude Academy
Quiz 1 of 1 · Claude Code in action
Course quiz
Quiz · 3 min
Steer the work
  Steering long sessions
Configure Claude
  A CLAUDE.md that follows
  Verification skills
  Permission modes
  Hooks
Automate repeat work
  Scheduled tasks and headless
  GitHub Actions and Code Review
Verify and share
  Trust it: Verifying unsupervised runs
  Plugins
Quiz
  Course quiz
Completion badge