GitHub Actions and Code Review

Lesson 7 · 6 min

The best place to hand off repetitive work is the pull request. It's where review happens, where changes land, and where a lot of your busywork lives. There are two ways to put Claude to work there, and they solve different problems. One is a managed service you turn on. The other is a GitHub Action you wire up yourself. Let's walk through both and figure out when to reach for each.

The managed path: Code Review

The simplest option is Code Review. It's an Anthropic-hosted service that reviews your pull requests through the Claude GitHub app. There's nothing for you to build or host. You turn it on, and it starts posting findings as inline comments right on the lines that matter.

An Owner of your Claude organization enables it from the Claude Code admin settings. You'll find a Code review section with an Allow code review switch that starts the setup.

From there the Owner installs the Claude GitHub app, picks which repos it watches, and decides when it runs. If the Owner isn't also an owner of the GitHub organization, someone who is has to install and link the app first. You have three choices for timing:

  • Once when a PR opens
  • On every push to the PR
  • Only when someone comments @claude review

Once it's on, everything runs on Anthropic's infrastructure. A set of review agents analyzes the diff against your full codebase, not just the changed lines in isolation. The service then posts findings as inline comments on the specific lines, tagged by severity, with a summary table in the check run.

Each finding arrives as a comment from Claude with an explanation of the problem and a suggested fix.

The nice part is that it deduplicates and ranks the findings. Instead of a wall of nitpicks, you read a handful of real issues worth your attention.

What Code Review will and won't do

A few boundaries to keep in mind:

  • It never approves or blocks the PR. The judgment call stays with a human. Claude flags things; you decide.
  • It doesn't push fixes. The service posts findings only.
  • It's available on Team and Enterprise plans.

Since the service only posts findings, acting on one is your move: fix the code and push. To check your fix before you push, run /code-review in Claude Code from your own terminal. It runs a separate review of your diff, and its --fix flag applies that review's findings to your working tree.

The do-it-yourself path: the GitHub Action

Code Review handles review. When the job goes beyond that, reach for the GitHub Action. It's for custom CI: implementing changes from a comment, running scheduled reports, anything you'd normally write a workflow for. It can run the agent on PR comments, on a schedule, or on any other GitHub event.

Setup starts inside Claude Code. Run the /install-github-app command; you'll need admin rights on the repo. The command walks you through installing the GitHub app and storing your Anthropic API key as a secret on the repo.

The action itself is anthropics/claude-code-action@v1. Here are the inputs you'll actually use:

  • anthropic_api_key: required when the run calls the Claude API, unless you authenticate another way. The alternatives are claude_code_oauth_token (from a Claude subscription) and workload identity federation (set up through a Claude Console service account, so there's no stored secret). Not used with the cloud providers below.
  • github_token: optional. Leave it out and the action authenticates as the Claude GitHub app you installed at setup. Pass a token only to override that.
  • trigger_phrase: what the action listens for in comments. Defaults to @claude.
  • use_bedrock / use_vertex / use_foundry: route the run through Amazon Bedrock, Google Cloud's Agent Platform, or Microsoft Foundry instead of the Claude API, signing in with your cloud account rather than an API key.
  • prompt: the instruction for an automated run. Set it and Claude runs on the event without waiting for a mention. Leave it out and the action waits for the trigger phrase.
  • claude_args: a string of CLI arguments passed straight through to Claude Code.
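To see how the authentication inputs swap in for one another, here's a rough sketch of two alternative steps sections. The secret names, the AWS region, and the use of aws-actions/configure-aws-credentials to sign in are assumptions for illustration, so adjust them to your own setup.

```yaml
# Option A: a subscription token instead of an API key.
# Assumption: the token is stored in a secret named CLAUDE_CODE_OAUTH_TOKEN.
steps:
  - uses: anthropics/claude-code-action@v1
    with:
      claude_code_oauth_token: ${{ secrets.CLAUDE_CODE_OAUTH_TOKEN }}
---
# Option B: route the run through Amazon Bedrock.
# Assumptions: the role secret name and the region are placeholders,
# and the job has id-token: write so it can assume the role.
steps:
  - uses: aws-actions/configure-aws-credentials@v4
    with:
      role-to-assume: ${{ secrets.AWS_ROLE_TO_ASSUME }}
      aws-region: us-west-2
  - uses: anthropics/claude-code-action@v1
    with:
      use_bedrock: "true"  # no anthropic_api_key on this path
```

Neither option sets prompt, so both wait for the trigger phrase. If you pick a model on the Bedrock path, check the model ID format your provider expects, since it may differ from the Claude API name.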

A workflow that responds to @claude

Drop a workflow into .github/workflows/claude.yaml and it listens for @claude in PR comments and issue comments. The id-token: write permission lets the action sign in as the Claude GitHub app. Here's the whole file:

yaml
name: Claude Code
on:
  issue_comment:
    types: [created]
  pull_request_review_comment:
    types: [created]
jobs:
  claude:
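    # Skip the job unless the comment mentions @claude
    if: contains(github.event.comment.body, '@claude')
    runs-on: ubuntu-latest
    permissions:
      contents: write       # push commits
      pull-requests: write  # comment on pull requests
      issues: write         # comment on issues
      id-token: write       # sign in as the Claude GitHub app
      actions: read         # read workflow runs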
    steps:
      - uses: actions/checkout@v6
        with:
          fetch-depth: 1
      - uses: anthropics/claude-code-action@v1
        with:
          anthropic_api_key: ${{ secrets.ANTHROPIC_API_KEY }}
          claude_args: "--max-turns 5 --model claude-sonnet-5"

Now when someone comments "@claude implement the spec in the linked Linear issue" on a pull request, the action picks it up. Claude pushes commits and posts comments describing what it did.
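If you change the trigger phrase, it has to change in two places: the job's if condition and the trigger_phrase input. Here's a minimal sketch of the jobs section, where /claude is a made-up phrase chosen for illustration.

```yaml
jobs:
  claude:
    # GitHub checks this first; if it's false, the job never starts.
    # Assumption: "/claude" is a hypothetical custom phrase.
    if: contains(github.event.comment.body, '/claude')
    runs-on: ubuntu-latest
    permissions:
      contents: write
      pull-requests: write
      issues: write
      id-token: write
      actions: read
    steps:
      - uses: actions/checkout@v6
        with:
          fetch-depth: 1
      - uses: anthropics/claude-code-action@v1
        with:
          anthropic_api_key: ${{ secrets.ANTHROPIC_API_KEY }}
          # The action checks this second; keep it in sync with the if above.
          trigger_phrase: "/claude"
```

The if line saves you from starting a runner for every comment. If the two values drift apart, either the job never starts or it starts and the action finds no trigger to respond to.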

A workflow that runs on a schedule

The same action works for a daily rollup. A cron trigger fires at, say, 9:00 UTC, the action runs your prompt, and you read the rollup in that run's log. A scheduled run doesn't post a comment on its own. Add a workflow_dispatch trigger and you can also kick it off manually from the Actions tab:

yaml
name: Daily report
on:
  schedule:
    - cron: "0 9 * * *"  # every day at 9:00 UTC
  workflow_dispatch:     # manual runs from the Actions tab
jobs:
  report:
    runs-on: ubuntu-latest
    permissions:
      contents: read
      issues: read
      id-token: write
    steps:
      - uses: anthropics/claude-code-action@v1
        with:
          anthropic_api_key: ${{ secrets.ANTHROPIC_API_KEY }}
          prompt: "Generate a summary of yesterday's commits and open issues"
          claude_args: |
            --allowedTools "mcp__github__list_commits,mcp__github__list_issues"

When the action runs, you can watch it work through the steps in the Actions tab, just like any other GitHub workflow.
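Because a scheduled run leaves its rollup in the log, you have to ask for anything more visible. One possible variant of the jobs section has Claude file the summary as an issue. It assumes the gh CLI is available and authenticated inside the run, and that the Bash(gh issue create:*) pattern matches how your version of Claude Code scopes shell commands. The prompt wording and issue title are just examples.

```yaml
jobs:
  report:
    runs-on: ubuntu-latest
    permissions:
      contents: read
      issues: write  # raised from read, since the job now creates an issue
      id-token: write
    steps:
      # Checking out the repo lets gh work out which repository to target.
      - uses: actions/checkout@v6
      - uses: anthropics/claude-code-action@v1
        with:
          anthropic_api_key: ${{ secrets.ANTHROPIC_API_KEY }}
          # Assumption: example wording and title.
          prompt: |
            Summarize yesterday's commits and open issues,
            then file the summary with gh issue create, titled "Daily report".
          # Assumption: gh is authenticated and this tool pattern is accepted.
          claude_args: |
            --allowedTools "mcp__github__list_commits,mcp__github__list_issues,Bash(gh issue create:*)"
```

The trade-off is that the job is no longer read-only, so the extra allowance is kept to a single command rather than all of gh.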

Tuning the run with claude_args

The claude_args input is where the fine-tuning happens. A few knobs worth knowing:

  • Turn limit. --max-turns 5 puts a hard cap on the agent loop, so it can't run forever.
  • Permission mode. For an unattended job, pick a mode that doesn't stop to ask for approval, since no one is there to answer.
  • Allowed tools. Give the job exactly what it needs and nothing more. For a report, that means read-only.
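Put together, those three knobs might look like this on the daily report step. Treat it as a sketch: the --permission-mode dontAsk setting is an assumption, so confirm the mode names your version of Claude Code supports before relying on it.

```yaml
- uses: anthropics/claude-code-action@v1
  with:
    anthropic_api_key: ${{ secrets.ANTHROPIC_API_KEY }}
    prompt: "Generate a summary of yesterday's commits and open issues"
    # Line 1: cap the agent loop at five turns.
    # Line 2 (assumption): a mode that denies unapproved tools instead of prompting.
    # Line 3: allow only the two read-only tools the report needs.
    claude_args: |
      --max-turns 5
      --permission-mode dontAsk
      --allowedTools "mcp__github__list_commits,mcp__github__list_issues"
```

The comments sit above claude_args rather than inside it because everything in that block is passed to the action as part of the string.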

Which one should you use?

Here's the short version:

  • For PR reviews, take the managed path. Enable Code Review, let the GitHub app post inline findings, then fix the code and push.
  • For anything beyond review, reach for the action. Run /install-github-app for setup, write one workflow for @claude mentions and one for cron, and do your tuning in claude_args.

Start with the managed service. Move to the action the moment you need Claude to actually do something in CI, not just comment on it.