Hooks

Here's the problem with telling Claude to do something in a CLAUDE.md file: it's a request, not a guarantee. You can write "always format after editing" and Claude will usually listen. Usually. But on a long run you're not watching, "usually" isn't good enough. A hook fixes that. A hook is deterministic code that runs at a fixed point in the loop, so it can guarantee behavior instead of hoping for it. It turns a rule from "Claude usually listens" into "Claude can't skip it."

That's the whole pitch. Now let's look at how it actually works.

The hook events

Claude Code fires around 30 hook events over the course of a session. You don't need to know all of them, and the hooks reference lists every one. There's a small handful you'll reach for again and again, and they line up with points in the agentic loop where you'd want to step in.

Here's how they sit in the loop. A session starts, prompts come in, tools get called, and the turn eventually ends. Each of those moments has a hook you can hang code on.
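
If you want to watch that order for yourself, one option is a tiny logging hook registered under several events at once. This is a minimal sketch, assuming jq is installed and that Claude Code passes each hook a JSON payload on standard input with a hook_event_name field, plus tool_name on tool events. The names trace.sh and hook-trace.log are hypothetical.

```bash
mkdir -p .claude/hooks
cat > .claude/hooks/trace.sh <<'EOF'
#!/bin/bash
# Hypothetical logger: appends one line per event to a made-up log file.
log="${CLAUDE_PROJECT_DIR:-.}/.claude/hook-trace.log"

# Assumes the payload has hook_event_name; tool_name is absent on non-tool events.
jq -r '[.hook_event_name, (.tool_name // "-")] | join(" ")' >> "$log"

# Print nothing and exit 0 so the hook never changes what Claude does.
exit 0
EOF
chmod +x .claude/hooks/trace.sh
```

Register the same script under each event you're curious about, run a short session, and the log reads as a timeline of the loop.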

The ones worth knowing:

  • PreToolUse fires before a tool call. This is your enforcement primitive. It's the one that can stop something before it happens.
  • PostToolUse fires after a successful tool call. This is usually where auto-formatting or linting goes.
  • Stop fires when Claude wants to end its turn. You can refuse and say "no, you're not done yet" if some condition isn't met. There's a matching SubagentStop for when a sub-agent finishes.
  • PreCompact and PostCompact fire before and after compaction, the step where Claude condenses a long conversation to free up context.
  • InstructionsLoaded fires when a CLAUDE.md or rule file loads. Handy for auditing what actually made it into context.
  • SessionStart fires when a session starts or resumes, and it's where you prime the environment. Use the startup matcher if you only want it on fresh starts.
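
To make the "always format after editing" rule concrete, here's a minimal sketch of a PostToolUse hook. It assumes jq is installed, that you register it with a matcher like Edit|Write, and that those tools report the edited file as tool_input.file_path. The script name is hypothetical, and gofmt and black are just example formatters, so swap in whatever your project uses.

```bash
mkdir -p .claude/hooks
cat > .claude/hooks/format-after-edit.sh <<'EOF'
#!/bin/bash
# Hypothetical PostToolUse hook: formats the file Claude just edited.
# Assumes the payload on stdin carries tool_input.file_path.
file=$(jq -r '.tool_input.file_path // empty')

# Nothing to do if there is no path or the file no longer exists.
[ -f "$file" ] || exit 0

# Example formatters only. On failure, exit 2 so the error text reaches Claude.
case "$file" in
  *.go) gofmt -w "$file" || exit 2 ;;
  *.py) black --quiet "$file" || exit 2 ;;
esac
exit 0
EOF
chmod +x .claude/hooks/format-after-edit.sh
```

Files with any other extension pass through untouched.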

One thing that trips people up: to re-inject context after compaction, don't use PostCompact. Use SessionStart with the compact matcher. That's the one that actually gets its output back into the conversation.

PreToolUse: returning a decision as JSON

PreToolUse is where the real power is, because it can block a tool call before it runs. You talk back to Claude by printing JSON to standard out and exiting zero. The key field is permissionDecision, and in everyday use it takes one of three values:

  • allow: let the call through
  • deny: stop the call
  • ask: hand it back to the user to decide

There's technically a fourth value, defer, but it only applies to non-interactive -p runs where a calling process pauses the tool and resumes it later. You'll rarely reach for it.

A deny response looks like this:

```json
{
  "hookSpecificOutput": {
    "hookEventName": "PreToolUse",
    "permissionDecision": "deny",
    "permissionDecisionReason": "Don't push to main. Open a pull request instead."
  }
}
```
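
Something has to decide when to print that JSON. Here's a minimal sketch of a script that could do it, assuming jq is installed and the hook is registered on the Bash tool. The name deny-push-main.sh is hypothetical, and the regular expression is a rough illustration rather than a complete check.

```bash
mkdir -p .claude/hooks
cat > .claude/hooks/deny-push-main.sh <<'EOF'
#!/bin/bash
# Hypothetical PreToolUse hook: denies commands that look like a push to main.
# The pattern is an assumption for illustration, not an exhaustive rule.
# When nothing matches, it prints nothing and exits 0, making no decision.
jq --arg reason "Don't push to main. Open a pull request instead." '
  if (.tool_input.command // "" | test("git push .*\\bmain\\b")) then {
    hookSpecificOutput: {
      hookEventName: "PreToolUse",
      permissionDecision: "deny",
      permissionDecisionReason: $reason
    }
  } else empty end'
EOF
chmod +x .claude/hooks/deny-push-main.sh
```

The pattern only sees the command text, so a bare git push run while main is checked out would slip past it. A stricter version would check the current branch too.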

Instead of blocking a call, you can rewrite it. Return allow or ask with updatedInput. With ask, you see the rewritten call and approve it. With allow, it runs without a prompt:

```json
{
  "hookSpecificOutput": {
    "hookEventName": "PreToolUse",
    "permissionDecision": "ask",
    "updatedInput": {
      "command": "..."
    }
  }
}
```

That's how you'd redact a secret out of a bash command and still let it run. One catch: updatedInput replaces the whole input object, so you have to echo back the fields you aren't changing, or you'll lose them.
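
That catch is easiest to see side by side. This is a small sketch, assuming jq is installed. The payload is made up: the timeout and description fields and both npm commands are illustrative stand-ins for whatever the real call carries.

```bash
# Hypothetical payload with two fields besides the command.
input='{"tool_input":{"command":"npm test","timeout":60000,"description":"Run tests"}}'

# Lossy: builds a fresh object, so timeout and description disappear.
lossy=$(printf '%s' "$input" | jq -c '{command: "npm run test:unit"}')

# Safe: starts from the original tool_input and overwrites only one field.
safe=$(printf '%s' "$input" | jq -c '.tool_input | .command = "npm run test:unit"')

echo "$lossy"  # {"command":"npm run test:unit"}
echo "$safe"   # {"command":"npm run test:unit","timeout":60000,"description":"Run tests"}
```

Editing the original object also means your hook doesn't need to know every field the tool accepts.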

Exit codes, for hooks that don't return JSON

Not every hook needs to speak JSON. For simpler hooks, exit codes do the job. There are three cases that matter.

  • 0 is success. If standard out is JSON, Claude parses it. Plain text is ignored on most events, but on SessionStart, UserPromptSubmit, and UserPromptExpansion, it gets added to context. That's exactly what lets a hook restore state after a compact.
  • 2 is a blocking error. Standard error gets fed back to Claude as context. This code blocks on almost every event.
  • Anything else is non-blocking. Standard error gets logged, and Claude carries on.

The one that catches people out is exit code 1. It feels like an error, but it does not block. Claude runs the command anyway. So if you meant to stop something, exit 2, not 1.
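
Here's a minimal sketch of a PreToolUse hook that blocks with nothing but an exit code. It assumes jq is installed and the hook watches the Bash tool. The name block-rm.sh is hypothetical, and the substring check is deliberately crude.

```bash
mkdir -p .claude/hooks
cat > .claude/hooks/block-rm.sh <<'EOF'
#!/bin/bash
# Hypothetical PreToolUse hook that blocks via exit code 2.

# If jq is missing or the payload won't parse, block instead of letting the call through.
cmd=$(jq -r '.tool_input.command // ""') || {
  echo "Hook could not read its input, so the call was blocked." >&2
  exit 2
}

# Illustrative check only: a plain substring match.
if [[ "$cmd" == *"rm -rf"* ]]; then
  echo "Blocked: rm -rf is not allowed. Delete specific files instead." >&2
  exit 2  # exit 1 here would report an error and let the command run
fi
exit 0
EOF
chmod +x .claude/hooks/block-rm.sh
```

The first check is there for the same reason. A guard that fails without exiting 2 doesn't block anything, so this one turns its own failures into exit 2.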

A few more wrinkles. Exit 2 can even block Stop, which is how you tell Claude it's not done. PostToolUse fires after the tool has already run, so exit 2 there is too late to stop the call, though it can still feed text back to Claude. And a few events ignore blocking entirely, like Notification and SessionStart. SessionStart shows your standard error only to you, Notification ignores it, and both carry on regardless.
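
Gating Stop might look like this minimal sketch. It assumes jq is installed and that the Stop payload includes a stop_hook_active flag, set to true when Claude is already continuing because of a Stop hook. Both require-tests.sh and run-tests.sh are hypothetical names, so point the second one at your real test command.

```bash
mkdir -p .claude/hooks
cat > .claude/hooks/require-tests.sh <<'EOF'
#!/bin/bash
# Hypothetical Stop hook: refuses to end the turn while tests fail.

# Assumed field: let Claude stop if it's already continuing from a Stop hook.
if [ "$(jq -r '.stop_hook_active // false')" = "true" ]; then
  exit 0
fi

cd "${CLAUDE_PROJECT_DIR:-.}" || exit 0

# run-tests.sh is a placeholder for your project's test command.
if ! output=$(./run-tests.sh 2>&1); then
  echo "Tests are failing. Fix them before finishing:" >&2
  printf '%s\n' "$output" | tail -n 20 >&2  # send only the last 20 lines
  exit 2
fi
exit 0
EOF
chmod +x .claude/hooks/require-tests.sh
```

The flag check trades strictness for safety. Claude gets one forced retry, and a test it can't fix won't keep the turn going forever.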

A real guardrail: redact instead of block

Let's tie it together with something practical. Say you want a PreToolUse guardrail on the Bash tool. You register a hook in a settings file. Put this one in .claude/settings.json and commit it so your whole team gets it:

```json
{
  "hooks": {
    "PreToolUse": [
      {
        "matcher": "Bash",
        "hooks": [
          {
            "type": "command",
            "command": "${CLAUDE_PROJECT_DIR}/.claude/hooks/redact-secrets.sh",
            "args": []
          }
        ]
      }
    ]
  }
}
```

The matcher picks the tool to watch, and an optional if field on the hook can narrow it to a specific command, such as "if": "Bash(curl *)". Run /hooks to check that the hook is registered.
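
As a sketch, assuming the if field sits next to type and command on the hook entry, the narrowed version would look roughly like this:

```json
{
  "hooks": {
    "PreToolUse": [
      {
        "matcher": "Bash",
        "hooks": [
          {
            "type": "command",
            "if": "Bash(curl *)",
            "command": "${CLAUDE_PROJECT_DIR}/.claude/hooks/redact-secrets.sh",
            "args": []
          }
        ]
      }
    ]
  }
}
```

Narrowing saves a script run on unrelated commands, but the hook then never sees a secret passed to anything other than curl. For a security check, the broad matcher is often the safer choice.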

The obvious move is to return deny and stop a dangerous call, and that works. The lesser-known move is to return updatedInput and rewrite the call, so the command still runs, just without the secret in it.

Here's what that looks like in practice. Claude is asked to run a command that includes a live-looking secret. The hook intercepts it, spots the sk_live_ pattern, and swaps it for a placeholder before the command ever executes.

Here's the script, .claude/hooks/redact-secrets.sh. It needs jq, and you have to make it executable with chmod +x:

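```bash
#!/bin/bash
# Replaces live-looking keys before the command runs.
# jq reads the hook payload from stdin. updatedInput starts from the original
# tool_input, so every field other than command is kept.
# If no key matches, it prints nothing and the call proceeds as usual.
jq 'if (.tool_input.command // "" | test("sk_live_\\w+")) then {
  hookSpecificOutput: {
    hookEventName: "PreToolUse",
    permissionDecision: "ask",
    permissionDecisionReason: "Replaced a live key with a placeholder",
    updatedInput: (.tool_input | .command |= gsub("sk_live_\\w+"; "REDACTED"))
  }
} else empty end'
```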

It returns ask, so you approve the rewritten command. Returning allow would skip that prompt for every command the pattern matches. Once you approve it, the command runs without the secret. That's the difference between blocking and redacting, and it's the kind of thing a hook can enforce every single time.
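
Since a hook is just a program that reads JSON on standard input, you can try it without starting a session. Here's a minimal sketch of a helper for that. The name try_hook is hypothetical, the payload is an assumed, stripped-down version of what Claude Code sends, and the key and URL in the example are made up.

```bash
# Hypothetical helper: try_hook <script> <bash command to simulate>
# Builds a minimal, assumed PreToolUse payload and pipes it into the script.
try_hook() {
  jq -n --arg cmd "$2" '{
    hook_event_name: "PreToolUse",
    tool_name: "Bash",
    tool_input: {command: $cmd}
  }' | "$1"
}

# Example, with a fake key:
#   try_hook .claude/hooks/redact-secrets.sh 'curl -u sk_live_abc123: https://example.com'
```

For that input, updatedInput.command should come back as curl -u REDACTED: https://example.com, and a command with no key in it should produce no output at all.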

Preserving state across a compact

One more pattern worth setting up. When Claude compacts a long conversation, it drops a lot of detail. A SessionStart hook with the compact matcher runs right after compaction. Have it print a short summary of the files you've been working on. That summary goes back into context, so Claude picks up where it left off instead of starting cold. This one lists your uncommitted changes:

```json
{
  "hooks": {
    "SessionStart": [
      {
        "matcher": "compact",
        "hooks": [{ "type": "command", "command": "git status --short" }]
      }
    ]
  }
}
```
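
If you want more than a file list, point the command at a script instead. This is a minimal sketch, assuming the project is a git repository. The name compact-summary.sh is hypothetical, and the limits of 30 files and 5 commits are arbitrary choices.

```bash
mkdir -p .claude/hooks
cat > .claude/hooks/compact-summary.sh <<'EOF'
#!/bin/bash
# Hypothetical SessionStart (compact) hook: plain stdout is added to context.
cd "${CLAUDE_PROJECT_DIR:-.}" || exit 0

echo "Context was just compacted. Current working state:"
echo "Branch: $(git branch --show-current)"

echo "Uncommitted changes:"
git status --short | head -n 30   # arbitrary cap to keep the summary short

echo "Recent commits:"
git log --oneline -n 5 2>/dev/null  # stays quiet in a repo with no commits yet

# Exit 0 so the text above is treated as successful output.
exit 0
EOF
chmod +x .claude/hooks/compact-summary.sh
```

Keep the output short. Everything it prints takes up some of the context that compaction just freed.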

Wrapping up

Hooks turn a rule Claude usually follows into one it always follows. Reach past auto-formatting: guard tools with PreToolUse, gate the turn with Stop, and preserve state across a compact. The setup takes a little effort up front, but it pays back the first time it catches something on a run you weren't even watching.