Permission modes

Permission modes let you decide once what Claude is allowed to run without stopping to ask you. Instead of approving every action one prompt at a time, you pick a mode that matches the job and let Claude work at the level of trust you're comfortable with.

You've already met three of these modes while pressing shift-tab: manual, accept edits, and plan. Those cover the everyday, hands-on work. The other three are where hands-off Claude Code really lives, and the one to reach for there is auto.

The six permission modes

Here's the full set. Each mode draws a different line between what runs freely and what needs your sign-off.

  • Manual runs reads without prompting. Everything else asks first.
  • Accept edits runs reads, file edits, and common file system bash commands without asking. This is for iterating on code that you review after the fact.
  • Plan researches and proposes changes without editing anything. Reads run freely, and when auto mode is available, auto's classifier reviews the commands Claude runs to explore and lets the approved ones run without a prompt.
  • Auto runs actions without asking you first. Instead, a separate classifier model reviews most actions before they run.
  • Don't ask allows file reads inside your working directories and pre-approved tools. Anything that would prompt is auto-denied.
  • Bypass permissions skips all checks. This is the equivalent of the --dangerously-skip-permissions flag. Only run it inside an isolated container or virtual machine.
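
One way to keep the six modes straight is to treat them as a single decision: given a mode and an action, what happens next? Here's a toy model of that decision, not how Claude Code implements it. The function name, action categories, and outcome labels are all made up for illustration. It also makes two simplifying assumptions: reads stay inside your working directories, and plan falls back to asking when auto mode isn't available.

```python
MODES = ("manual", "accept edits", "plan", "auto",
         "don't ask", "bypass permissions")
# Hypothetical categories, coarser than the real permission rules.
ACTIONS = ("read", "edit", "fs command", "other command")


def decide(mode: str, action: str, preapproved: bool = False,
           auto_available: bool = True) -> str:
    """Hypothetical helper: return 'run', 'ask', 'classify', or 'deny'."""
    if mode not in MODES or action not in ACTIONS:
        raise ValueError(f"unknown mode or action: {mode!r}, {action!r}")
    # Bypass skips every check. Assumption: reads are in working directories.
    if mode == "bypass permissions" or action == "read":
        return "run"
    if mode == "manual":
        return "ask"
    if mode == "accept edits":
        return "run" if action in ("edit", "fs command") else "ask"
    if mode == "plan":
        if action == "edit":
            return "deny"  # plan proposes changes but never edits
        # Assumption: without auto mode, exploratory commands prompt you.
        return "classify" if auto_available else "ask"
    if mode == "auto":
        # Local edits go through; the classifier checks shell commands.
        return "run" if action == "edit" else "classify"
    # Only don't ask is left: anything that would prompt is denied.
    return "run" if preapproved else "deny"


for mode in MODES:
    print(f"{mode:<20}", [decide(mode, action) for action in ACTIONS])
```

Compare manual with don't ask: for anything you haven't pre-approved, manual's "ask" turns into "deny".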

Cycling with shift-tab

You don't need to memorize a command for each mode. Press shift-tab to cycle through the everyday ones: manual, accept edits, plan, and auto. The status bar at the bottom always shows which mode you're currently in, so you can glance down and know exactly what Claude is allowed to do.
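
You can picture the shortcut as stepping around a ring. This is a minimal sketch, assuming the modes come up in the order just listed and wrap back to manual after the last one. The helper name is hypothetical, and the status bar is the thing to trust.

```python
# Assumption: this order, wrapping from the last mode back to the first.
CYCLE = ("manual", "accept edits", "plan", "auto")


def after_presses(current: str, presses: int = 1) -> str:
    """Hypothetical helper: the mode you land on after N shift-tab presses."""
    return CYCLE[(CYCLE.index(current) + presses) % len(CYCLE)]


print(after_presses("manual", 2))  # plan
print(after_presses("auto"))       # manual
```

Don't ask and bypass permissions are left off this ring because they aren't among the everyday modes.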

How auto mode works

Auto is the hands-off mode. Claude runs on its own, but before most actions execute, a separate classifier model reviews them. The classifier guards intent. It's watching for moves that escalate beyond what you actually asked for.

Here's the kind of thing it's designed to block:

  • Production deploys and migrations
  • Force pushing, or piping downloaded code straight into a shell
  • Sending sensitive data to external endpoints
  • Irreversibly destroying files that existed before the session

And it waves through the everyday work: local edits in your project, installing dependencies from your lock file, read-only requests, and pushing to any branch of the repository you're working in, including the default branch. The exception is a non-default branch whose name marks it as a deploy target, such as production or gh-pages. The classifier judges a push there on its own merits instead of waving it through.
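
The push rules are the easiest ones to mix up, so here they are as plain if-statements. The real classifier is a model, not a rule list, so treat this as a rough stand-in. The function name and outcome labels are hypothetical, and the set of deploy names holds only the two examples mentioned here.

```python
# Assumption: only two example names; the classifier may recognize others.
DEPLOY_NAMES = {"production", "gh-pages"}


def triage_push(branch: str, default_branch: str, force: bool = False) -> str:
    """Hypothetical stand-in for how a push to your own repo is treated."""
    if force:
        return "block"  # force pushing is on the block list
    if branch == default_branch:
        return "allow"  # the default branch counts as everyday work
    if branch in DEPLOY_NAMES:
        return "judge"  # deploy target: neither auto-allowed nor auto-blocked
    return "allow"      # any other branch of the repo you're working in


print(triage_push("main", "main"))              # allow
print(triage_push("gh-pages", "main"))          # judge
print(triage_push("main", "main", force=True))  # block
```

The order of the checks matters: the default-branch test comes first, so the deploy-name exception only applies to other branches.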

What the classifier can't do

The classifier checks intent, not correctness. It won't tell you whether the code actually works. So if you ask Claude to refactor authentication and it writes broken authentication, the classifier waves the edit through, because a broken local edit isn't a dangerous action.
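
Here's a small sketch of that gap. A keyword filter stands in for the classifier, which is a big simplification, and every name in it (the functions, the file path, the token) is hypothetical. The bug in token_valid is deliberate.

```python
# Assumption: a crude keyword filter standing in for the classifier model.
RISKY_PATTERNS = ("git push --force", "| sh", "rm -rf")


def intent_ok(action: str) -> bool:
    """Looks only at what the action does, never at the code it produces."""
    return not any(pattern in action for pattern in RISKY_PATTERNS)


def token_valid(supplied: str, expected: str) -> bool:
    # Deliberate bug: a prefix match, so even an empty token is accepted.
    return expected.startswith(supplied)


def rejects_empty_token() -> bool:
    """A correctness test: True only if an empty token is refused."""
    return not token_valid("", "s3cret")


print(intent_ok("edit src/auth.py"))  # True: a local edit looks harmless
print(rejects_empty_token())          # False: the auth code is broken
```

The intent check passes and the code is still wrong. Only a test exposes the bug.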

That's why you pair auto mode with a stop hook that runs your tests. The two work together:

  • Auto mode watches what Claude is trying to do while it runs.
  • The stop hook confirms the code passes your tests once Claude finishes.

One guards intent before most actions; the other guards correctness after. Auto mode's guardrails are still evolving, so check the docs for the current block and allow lists.
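
A stop hook can be a short script. This is a minimal sketch that assumes a few things about the hook contract, so confirm them against the hooks docs: the event arrives as JSON on stdin, exit code 2 blocks the stop and feeds stderr back to Claude, other nonzero codes report an error without blocking, and a stop_hook_active field is true when Claude is already continuing because of a stop hook. The check function and the script's name are hypothetical.

```python
import json
import subprocess
import sys


def check(event: dict, test_cmd: list[str]) -> tuple[int, str]:
    """Hypothetical helper: run the tests, return (exit code, message)."""
    result = subprocess.run(test_cmd, capture_output=True, text=True)
    if result.returncode == 0:
        return 0, ""  # tests pass, so let Claude finish
    tail = (result.stdout + result.stderr)[-2000:]  # keep the message short
    # Assumption: this flag means a stop hook already sent Claude back once.
    if event.get("stop_hook_active"):
        # Assumption: exit code 1 reports the failure without blocking.
        return 1, "Tests still failing.\n" + tail
    # Assumption: exit code 2 blocks the stop and shows stderr to Claude.
    return 2, "Tests failed. Fix them before finishing.\n" + tail


# The test command comes in as arguments; with none given, do nothing.
if __name__ == "__main__" and len(sys.argv) > 1:
    code, message = check(json.load(sys.stdin), sys.argv[1:])
    print(message, file=sys.stderr, end="")
    sys.exit(code)
```

You'd register it as the stop hook's command with your own test runner as arguments, for example python3 stop_hook.py pytest -q. Blocking only on the first failure keeps a test Claude can't fix from trapping it in a loop.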

Don't ask, for unattended runs

Don't ask is the right move whenever no human is around to approve prompts: CI pipelines, scheduled jobs, overnight batches. Claude still runs whatever needs no approval in manual mode, such as file reads inside your working directories, plus the tools you pre-approved. Anything that would otherwise prompt gets auto-denied. That's the whole point: your pipeline keeps moving instead of hanging on an approval no one is there to give.
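
In a pipeline there's no shift-tab to press, so you set the mode when you launch Claude. The sketch below builds such a command. The flag names (-p, --permission-mode, --allowedTools), the dontAsk spelling, and the tool rule syntax are assumptions to verify with claude --help. The helper, prompt, and tool list are hypothetical.

```python
import shlex


def unattended_command(prompt: str, allowed_tools: list[str]) -> list[str]:
    """Hypothetical helper: build the argv for a run with no human present."""
    # Assumption: -p runs non-interactively and dontAsk names the mode.
    cmd = ["claude", "-p", prompt, "--permission-mode", "dontAsk"]
    if allowed_tools:
        # Assumption: pre-approved tools go in as a comma-separated list.
        cmd += ["--allowedTools", ",".join(allowed_tools)]
    return cmd


cmd = unattended_command("Fix the failing tests", ["Edit", "Bash(pytest)"])
print(shlex.join(cmd))  # shell-quoted form, ready to paste into a CI step
```

The tool list deserves the most thought. Leave out something the job needs and that action is denied rather than prompted, so the run can end without doing the work.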

Match the mode to the job

There are six permission modes, and you reach the everyday ones by pressing shift-tab. To sum up the hands-off ones:

  • Auto is the hands-off mode. The classifier checks intent before most actions, and a stop hook checks correctness after.
  • Don't ask covers unattended pipelines where no one is there to approve.
  • Bypass permissions belongs only inside isolated containers and VMs.
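
If it helps, you can boil the choice down to a few yes-or-no questions. This is one possible rule of thumb, not an official one: the function, its parameters, and the order of the questions are all assumptions.

```python
def pick_mode(attended: bool = True, research_only: bool = False,
              hands_off: bool = False, review_after: bool = False,
              skip_checks: bool = False, isolated: bool = False) -> str:
    """Hypothetical helper; the order of the questions is an assumption."""
    if skip_checks:
        if not isolated:
            raise ValueError("bypass needs an isolated container or VM")
        return "bypass permissions"
    if not attended:
        return "don't ask"     # nobody is there to answer a prompt
    if research_only:
        return "plan"          # propose changes without editing
    if hands_off:
        return "auto"          # pair it with a stop hook that runs tests
    if review_after:
        return "accept edits"  # iterate now, review the diff later
    return "manual"            # everything except reads asks first


print(pick_mode(attended=False))  # don't ask
print(pick_mode(hands_off=True))  # auto
```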

Pick the mode that fits what you're doing, and let Claude run at that level.