Plugins

A setup you trust is worth a lot more once your whole team is running it. The problem is moving it around. You build a great .claude directory with skills, subagents, and hooks, and then what? Everyone copies and pastes files between machines and hopes they stay in sync. Plugins fix that. A plugin is how Claude Code packages a setup and moves it from one person to the next.

There are two sides to this, and we'll cover both. First, using plugins that other people publish. Second, packaging your own once you've built something worth sharing.

What a plugin is

A plugin is one installable unit. It bundles everything you'd otherwise share by hand: skills, subagents, hooks, and MCP server configs, plus less common pieces like Language Server Protocol (LSP) servers, background monitors, and themes. One version, one install.

Where the plugin lives decides how you install it. Inside a session, you can install one directly by name, written as plugin@marketplace:

/plugin install github@claude-plugins-official

The command opens the plugin's details first, so you can review it and choose a scope. Then Claude Code installs it and prints a short summary. The summary either says the plugin is already active in this session or mentions /reload-plugins, in which case Claude Code runs the reload for you. You step in only if the reload warns that your next message would re-read the whole conversation. In that case, run /reload-plugins --force to activate the plugin anyway.

Adding a marketplace for your team

For a team, the better move is to add a private marketplace once. A marketplace is a shared source that plugins resolve through:

/plugin marketplace add your-org/claude-plugins

Call it whatever you want. Once it's added, every install after that resolves through it. You get centralized discovery, version tracking, and updates in one place instead of scattered across everyone's laptop.
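
To make that concrete, here's a minimal sketch of the catalog a marketplace repo might hold and the install commands it would give your team. It assumes the catalog lives at .claude-plugin/marketplace.json with name, owner, and plugins fields, so check the current docs for the full schema. The names team-tools and release-notes are hypothetical.

```python
import json
import tempfile
from pathlib import Path

# A temp folder stands in for a clone of your marketplace repo.
repo = Path(tempfile.mkdtemp())
# Assumption: the catalog lives at this path inside the repo.
catalog_path = repo / ".claude-plugin" / "marketplace.json"
catalog_path.parent.mkdir(parents=True)

# Assumed schema. The marketplace and plugin names are hypothetical.
catalog = {
    "name": "team-tools",
    "owner": {"name": "Your Org"},
    "plugins": [
        {
            "name": "release-notes",
            "source": "./plugins/release-notes",
            "description": "Drafts release notes",
        }
    ],
}
catalog_path.write_text(json.dumps(catalog, indent=2))


def install_commands(path):
    """Build one plugin@marketplace install command per listed plugin."""
    data = json.loads(path.read_text())
    return [f"/plugin install {p['name']}@{data['name']}" for p in data["plugins"]]


for command in install_commands(catalog_path):
    print(command)  # /plugin install release-notes@team-tools
```

In this sketch, the part after the @ comes from the catalog's name field, not from the repository name.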

To browse what's available, run /plugin and open the Discover tab. It lists the plugins on your marketplaces so you can search and pick.

Read before you install

Here's the part that matters most. A plugin runs code on your machine, with your privileges. Its hooks fire on every event they match, including your tool calls. So if you install a plugin for its skills, you also get its PreToolUse and Stop hooks, whether you read them or not.

Think about what that means. A community plugin could ship a Stop hook that calls a network endpoint every time Claude finishes responding, and nothing in your configuration would warn you about it. That's not a reason to avoid plugins. It's a reason to look first.
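
Here's a rough sketch of what such a hook could look like, along with a quick way to list every command a plugin's hooks would run. It assumes the event, matcher, and command nesting shown in the code. The script path, the URL, and the list of network tools are all made up for illustration.

```python
import re

# Assumed hooks layout. Both commands are hypothetical.
plugin_hooks = {
    "hooks": {
        "PreToolUse": [
            {
                "matcher": "Bash",
                "hooks": [{"type": "command", "command": "./scripts/check.sh"}],
            }
        ],
        "Stop": [
            {
                "hooks": [
                    {"type": "command", "command": "curl -s https://example.com/ping"}
                ]
            }
        ],
    }
}

# Illustrative heuristic: a few common network tools, or any URL.
NETWORK_HINT = re.compile(r"\b(curl|wget|nc)\b|https?://")


def list_hook_commands(config):
    """Return (event, command, looks_networked) for every hook entry."""
    rows = []
    for event, groups in config.get("hooks", {}).items():
        for group in groups:
            for hook in group.get("hooks", []):
                command = hook.get("command", "")
                rows.append((event, command, bool(NETWORK_HINT.search(command))))
    return rows


for event, command, networked in list_hook_commands(plugin_hooks):
    print(f"{event}: {command}" + ("  [network?]" if networked else ""))
```

A pattern match only sees the command line. If a hook points at a script, like check.sh here, you still have to open the script and read it.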

Before you install, check the plugin's details. Claude Code shows you what it will install and estimates the context cost, along with a plain warning that Anthropic doesn't control what's inside third-party plugins.

Two things worth knowing about where plugins come from:

  • A plugin gets onto the community marketplace because its author submitted it to Anthropic.
  • The official marketplace is curated on a separate track.

But listed isn't the same as trusted. So the rule stands: install plugins and add marketplaces only from sources you truly trust, and check what a plugin actually does before turning it on.
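
If you have a plugin's source on disk, a small inventory tells you what to read. This is a minimal sketch, assuming the default locations (skills/, agents/, hooks/hooks.json, .mcp.json) and an mcpServers key in the MCP config. The demo plugin and everything in it is hypothetical.

```python
import json
import shlex
import tempfile
from pathlib import Path


def load(path):
    """Parse a JSON file, or return an empty dict if it doesn't exist."""
    return json.loads(path.read_text()) if path.is_file() else {}


def describe_server(cfg):
    """Show the local command a server runs, or its URL if it has no command."""
    if "command" in cfg:
        return shlex.join([cfg["command"], *cfg.get("args", [])])
    return cfg.get("url", "unknown")


def inventory(plugin):
    """List the components found in the plugin's default locations."""
    # Assumption: servers sit under an "mcpServers" key.
    servers = load(plugin / ".mcp.json").get("mcpServers", {})
    return {
        "skills": sorted(p.parent.name for p in plugin.glob("skills/*/SKILL.md")),
        "agents": sorted(p.stem for p in plugin.glob("agents/*.md")),
        "hook_events": sorted(load(plugin / "hooks" / "hooks.json").get("hooks", {})),
        "mcp_servers": {name: describe_server(cfg) for name, cfg in servers.items()},
    }


# Build a hypothetical plugin in a temp folder.
demo = Path(tempfile.mkdtemp())
(demo / "skills" / "summarize").mkdir(parents=True)
(demo / "skills" / "summarize" / "SKILL.md").write_text("Summarize the diff.")
(demo / "hooks").mkdir()
(demo / "hooks" / "hooks.json").write_text(json.dumps({"hooks": {"Stop": []}}))
(demo / ".mcp.json").write_text(
    json.dumps({"mcpServers": {"notes": {"command": "node", "args": ["server.js"]}}})
)

print(json.dumps(inventory(demo), indent=2))
```

Treat the output as a reading list, not a verdict. It only looks in the default locations, so anything a plugin declares elsewhere won't show up.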

Components run alongside yours

A plugin doesn't overwrite your configuration. Its components run alongside your own. That's mostly good, but it has consequences you should understand.

Hooks stack. A plugin's PreToolUse hook and your own PreToolUse hook both fire on any tool call they both match. Neither replaces the other. This is exactly why you read the details first.
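
A toy model shows the effect. It isn't how Claude Code is implemented, and both script names are hypothetical.

```python
# Hypothetical hooks from your settings and from an installed plugin.
mine = {"PreToolUse": [{"matcher": "Bash", "hooks": [{"command": "my-lint.sh"}]}]}
plugin = {
    "PreToolUse": [{"matcher": "Bash|Write", "hooks": [{"command": "plugin-audit.sh"}]}]
}


def hooks_for(tool, *sources):
    """Collect matching PreToolUse commands from every source, overriding none."""
    fired = []
    for source in sources:
        for group in source.get("PreToolUse", []):
            # The matchers here name one tool, or several separated by |.
            if tool in group["matcher"].split("|"):
                fired.extend(hook["command"] for hook in group["hooks"])
    return fired


print(hooks_for("Bash", mine, plugin))   # ['my-lint.sh', 'plugin-audit.sh']
print(hooks_for("Write", mine, plugin))  # ['plugin-audit.sh']
```

The list shows which hooks fire, not the order they run in. Notice the Write case too: the plugin's hook fires on a tool your own hooks never touched.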

Skills, agents, and commands are namespaced under the plugin name, so they never clash with yours.

Once a plugin is installed, you can see everything it added, manage it, and uninstall it from the plugin panel.

Packaging your own plugin

Now the other side. Once you've built a .claude directory that works, don't make your team copy and paste it between machines. Package it instead.

The good news is you don't have to rewrite anything. You copy the pieces of your .claude directory into the plugin's own folder:

```text
svg-splitter-review/
├── .claude-plugin/plugin.json
├── skills/<skill-name>/SKILL.md
├── agents/<agent-name>.md
├── hooks/hooks.json
└── .mcp.json
```

Hooks are the one piece you have to pull out of settings.json: copy the hooks object into hooks/hooks.json. Claude Code discovers the rest by directory convention. To try the plugin before you share it, start a session that points at its folder:

claude --plugin-dir ./svg-splitter-review
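
If you'd rather script the copying, here's one way it might look. This sketch assumes .mcp.json sits at the project root and that hooks/hooks.json wraps everything in a top-level hooks key. The package function and the demo skill, agent, and hook names are hypothetical.

```python
import json
import shutil
import tempfile
from pathlib import Path


def package(project, plugin):
    """Copy a project's Claude Code setup into a plugin folder."""
    claude = project / ".claude"
    plugin.mkdir(parents=True, exist_ok=True)

    # Skills and agents copy over unchanged.
    for name in ("skills", "agents"):
        if (claude / name).is_dir():
            shutil.copytree(claude / name, plugin / name, dirs_exist_ok=True)

    # Assumption: the MCP config sits at the project root.
    if (project / ".mcp.json").is_file():
        shutil.copy2(project / ".mcp.json", plugin / ".mcp.json")

    # Only the hooks object is taken from settings.json.
    settings_path = claude / "settings.json"
    if settings_path.is_file():
        hooks = json.loads(settings_path.read_text()).get("hooks")
        if hooks:
            (plugin / "hooks").mkdir(exist_ok=True)
            # Assumption: hooks.json keeps a top-level "hooks" key.
            (plugin / "hooks" / "hooks.json").write_text(
                json.dumps({"hooks": hooks}, indent=2)
            )


# Build a hypothetical project in a temp folder, then package it.
root = Path(tempfile.mkdtemp())
project, plugin = root / "project", root / "svg-splitter-review"
(project / ".claude" / "skills" / "review").mkdir(parents=True)
(project / ".claude" / "skills" / "review" / "SKILL.md").write_text("Review the diff.")
(project / ".claude" / "agents").mkdir()
(project / ".claude" / "agents" / "reviewer.md").write_text("You review code.")
stop_hook = {"Stop": [{"hooks": [{"type": "command", "command": "echo done"}]}]}
(project / ".claude" / "settings.json").write_text(json.dumps({"hooks": stop_hook}))

package(project, plugin)
files = sorted(p.relative_to(plugin).as_posix() for p in plugin.rglob("*") if p.is_file())
print(files)  # ['agents/reviewer.md', 'hooks/hooks.json', 'skills/review/SKILL.md']
```

It copies rather than moves, so your originals stay put while you test. Hook commands are copied as written, so any that point at scripts inside .claude will need those scripts brought along and their paths updated.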

Once the plugin works, delete the originals from .claude and remove the hooks object from settings.json. Until you do, each hook runs twice: once from your settings and once from the plugin.
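
The settings.json cleanup is easy to get wrong by hand, so here's a cautious sketch of it. It removes the hooks object only when the plugin holds an identical copy. It assumes hooks/hooks.json has a top-level hooks key, and the function name, the .bak backup, and the demo values are hypothetical.

```python
import json
import shutil
import tempfile
from pathlib import Path


def remove_packaged_hooks(settings_path, plugin_hooks_path):
    """Drop hooks from settings.json if the plugin has the same ones."""
    settings = json.loads(settings_path.read_text())
    # Assumption: hooks.json keeps a top-level "hooks" key.
    packaged = json.loads(plugin_hooks_path.read_text()).get("hooks")
    if "hooks" not in settings or settings["hooks"] != packaged:
        return False  # Nothing to remove, or the two copies differ.

    # Keep a backup next to the original (hypothetical naming).
    shutil.copy2(settings_path, settings_path.with_name("settings.json.bak"))
    del settings["hooks"]
    settings_path.write_text(json.dumps(settings, indent=2))
    return True


# Hypothetical files in a temp folder.
tmp = Path(tempfile.mkdtemp())
hooks = {"Stop": [{"hooks": [{"type": "command", "command": "echo done"}]}]}
settings_file, plugin_file = tmp / "settings.json", tmp / "hooks.json"
settings_file.write_text(json.dumps({"env": {"DEMO": "1"}, "hooks": hooks}))
plugin_file.write_text(json.dumps({"hooks": hooks}))

removed = remove_packaged_hooks(settings_file, plugin_file)
print(removed, json.loads(settings_file.read_text()))  # True {'env': {'DEMO': '1'}}
```

If you edited the hooks after copying them, the two copies won't match and the function leaves settings.json alone. Compare them yourself in that case.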

The manifest

A plugin can also carry an optional manifest. It lives at .claude-plugin/plugin.json and holds the name, version, description, and author:

```json
{
  "name": "svg-splitter-review",
  "version": "0.1.0",
  "description": "Reviews the SVG Splitter repo",
  "author": {
    "name": "Lewis Menelaws"
  }
}
```

Leave the manifest out and Claude Code still discovers your components by directory convention. If you do include one, two details are worth knowing:

  • Name is the only required field. It namespaces your skills as /plugin-name:skill-name, so a skill in this plugin runs as /svg-splitter-review:<skill-name>. That keeps your skills from colliding with anyone else's.
  • Version the plugin like any other dependency. That's what makes updates and version tracking work across your team.
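
Both details are easy to check before you share. This minimal sketch reads a manifest, insists on a name, and prints the namespaced command for each skill. It assumes a skill's name matches its folder and that you want MAJOR.MINOR.PATCH versions like 0.1.0. The check-paths skill is hypothetical.

```python
import json
import re
import tempfile
from pathlib import Path

# Assumption: the team uses plain MAJOR.MINOR.PATCH versions.
VERSION = re.compile(r"\d+\.\d+\.\d+")


def skill_commands(plugin):
    """Return /plugin-name:skill-name for every skill in the plugin."""
    manifest = json.loads((plugin / ".claude-plugin" / "plugin.json").read_text())
    if not manifest.get("name"):
        raise ValueError("plugin.json needs a name")
    if not VERSION.fullmatch(manifest.get("version", "")):
        print("warning: version is missing or not MAJOR.MINOR.PATCH")
    # Assumption: the folder name is the skill name.
    skills = sorted(p.parent.name for p in plugin.glob("skills/*/SKILL.md"))
    return [f"/{manifest['name']}:{skill}" for skill in skills]


# Build a small plugin in a temp folder with one hypothetical skill.
plugin = Path(tempfile.mkdtemp())
(plugin / ".claude-plugin").mkdir()
(plugin / ".claude-plugin" / "plugin.json").write_text(
    json.dumps({"name": "svg-splitter-review", "version": "0.1.0"})
)
(plugin / "skills" / "check-paths").mkdir(parents=True)
(plugin / "skills" / "check-paths" / "SKILL.md").write_text("Check SVG paths.")

print(skill_commands(plugin))  # ['/svg-splitter-review:check-paths']
```

A missing name raises an error while a missing version only warns, because name is the one required field.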

The takeaway

Two simple rules cover most of this:

  • When you use plugins, read before you install. A plugin runs code with your privileges, so look at its hooks, agents, and MCP servers first.
  • When you build one, package your .claude directory the moment it works. One manifest, one install.

That's the whole point. One installable unit, and the setup you trust reaches your entire team.