Scheduled tasks and headless

Lesson 6 · 7 min

Once you trust Claude to do a task, the next move is to stop doing it by hand. If it's the same prompt on a recurring trigger, you shouldn't have to sit there and kick it off yourself every time. This lesson covers two ways to hand that work off: cloud scheduled tasks (formerly called routines), where you build nothing, and headless mode, where you get full control from your own scripts.

Think of it as a spectrum. On one end you have cloud scheduled tasks that run on Anthropic's managed infrastructure. On the other end you have headless mode and the Agent SDK, which run Claude Code from your own code. Let's start with the end where you build the least.

Scheduled tasks: a saved prompt that runs in the cloud

A cloud scheduled task is the most direct way to automate repeat work. There's no script and no server. It bundles three things: a prompt, the repository it works on, and any connectors it needs. Then it runs that bundle in the cloud whenever it's triggered.

The key part is that the infrastructure is Anthropic's. There's no machine of yours staying on overnight, and there's no workflow file for you to maintain. You describe the job once and it just runs.

Despite the name, a scheduled task doesn't need a schedule. It can fire on three kinds of triggers:

  • A cron schedule, like every morning at 9am.
  • An HTTP POST to its API endpoint, so your own code can kick it off.
  • A GitHub event, like a new pull request landing.
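
The HTTP trigger is the one your own code touches, so here's a minimal sketch of it. The names fire_task, TASK_URL, and TASK_TOKEN are hypothetical. Set TASK_URL and TASK_TOKEN to the URL and token you copied when adding the API trigger.

```bash
# Hypothetical helper: POST to a scheduled task's API endpoint.
# TASK_URL and TASK_TOKEN are made-up names for values you supply.
# The /fire endpoint ships under the experimental-cc-routine-2026-04-01 beta header.
fire_task() {
  # --fail makes curl exit nonzero on an HTTP error status.
  # The :? expansions stop with a message if a variable is unset or empty.
  curl --fail --silent --show-error \
    --request POST \
    --header "Authorization: Bearer ${TASK_TOKEN:?set TASK_TOKEN first}" \
    --header "anthropic-beta: experimental-cc-routine-2026-04-01" \
    --header "anthropic-version: 2023-06-01" \
    --header "Content-Type: application/json" \
    --data '{"text": "Deploy finished."}' \
    "${TASK_URL:?set TASK_URL first}"
}
```

Call fire_task at the end of a deploy script, for example, and the deploy itself becomes the trigger.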

Anything that's the same prompt on a recurring trigger is a good fit. A morning dependency audit. A PR triager that fires when a new pull request comes in. A daily scan of your Sentry tickets to figure out what's most urgent.

Here's the mental model for what a scheduled task ties together: a prompt, the repo, connectors, and a trigger.

Two ways to create one

You can create a scheduled task from the web at claude.ai/code/routines. You give it a name, write the instructions describing what Claude should do in each session, pick a repository, and choose a trigger.

You can also create one from inside Claude Code without leaving your terminal. Just run the /schedule command and describe what you want in plain language, for example:

/schedule daily dependency audit at 9am

Same idea, either entry point. Pick whichever fits your flow.

Three things to know before you rely on cloud scheduled tasks

Before you lean on cloud scheduled tasks for anything important, keep these three limits in mind.

  • Cloud scheduled tasks are a research preview. Behavior and limits will keep moving, so don't be surprised if things change.
  • A recurring schedule runs at most hourly. If you need something more frequent, a cloud scheduled task isn't the tool.
  • Runs start from a fresh clone of your default branch and push to a claude/ branch, unless your prompt names another branch. There's one exception to the starting point: when a GitHub pull request event triggers the run and the pull request's repository is the first one in the scheduled task, that repository starts from the pull request's head commit. To control which branches a run can push to, use branch protection rules or rulesets on GitHub. GitHub applies them to the access you connected, so a rule that access can bypass won't block the push.
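
The last two limits are easy to check from a terminal. Here's a rough sketch, assuming standard five-field cron expressions and a remote named origin. Both function names are hypothetical.

```bash
# Hypothetical check: does a five-field cron expression fire at most hourly?
# A single fixed number in the minute field means at most one run per hour.
# Anything else (*, */15, 0,30) is rejected.
at_most_hourly() {
  case "${1%% *}" in
    [0-9] | [0-5][0-9]) return 0 ;;
    *) return 1 ;;
  esac
}

# Hypothetical helper: list the claude/ branches on the remote.
# Assumption: the remote is named origin.
list_claude_branches() {
  git ls-remote --heads origin 'claude/*' | sed 's#.*refs/heads/##'
}
```

By that check, "0 9 * * *" (daily at 9am) and "0 * * * *" (hourly) pass, while "*/15 * * * *" (every 15 minutes) doesn't.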

Headless mode: when you need your own environment

Cloud scheduled tasks are great when the work can run on Anthropic's infrastructure. But sometimes the job needs your environment, or logic wrapped around the run. That's when you drop to headless mode, which the docs now call non-interactive mode.

The core of headless mode is the -p flag (short for --print). It runs Claude Code as a one-shot command with no interactive UI. It reads standard input and writes standard output, so it pipes like any other shell tool:

git diff | claude -p "summarize the changes in this diff"
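
Since it's just another command, you can wrap your own logic around it. Here's a minimal sketch, assuming you're inside a git repository: the hypothetical summarize_diff skips the call entirely when there's nothing to summarize.

```bash
# Hypothetical wrapper: summarize changes against a base ref, e.g. main.
summarize_diff() {
  local changes
  changes=$(git diff "$1") || return 1

  # An empty diff means there's no reason to call Claude.
  if [ -z "$changes" ]; then
    echo "no changes"
    return 0
  fi

  # The diff goes in on standard input, the summary comes out on standard output.
  printf '%s\n' "$changes" | claude -p "summarize the changes in this diff"
}
```

Run summarize_diff main > summary.txt and the summary lands in a file like any other command's output.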

One thing worth knowing: on its own, -p loads the same context an interactive session would, including hooks, skills, plugins, MCP servers, and the CLAUDE.md file. To skip all of that, add --bare, covered below.

Getting structured output back

Because headless mode pipes like any shell tool, you'll often want structured data back instead of prose. Pair a JSON schema (--json-schema) with the JSON output format (--output-format json), and Claude will constrain its output to match your schema.

The object that matches your schema lands in the structured_output field of the JSON response. So you can pull it out with a jq command and pipe it into a database or another script:

```bash
claude -p "Extract the exported function names from src/core/style.js" \
  --output-format json \
  --json-schema '{"type":"object","properties":{"functions":{"type":"array","items":{"type":"string"}}},"required":["functions"]}' \
  | jq '.structured_output.functions'
```

That gives you a clean array you can hand to whatever comes next.
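
As one possible next step, here's a sketch that flags exported functions your tests never mention. It reuses the same schema. The function names are hypothetical, and "mentioned in a test file" is only a rough stand-in for "tested".

```bash
SCHEMA='{"type":"object","properties":{"functions":{"type":"array","items":{"type":"string"}}},"required":["functions"]}'

# Hypothetical helper: print one exported function name per line.
# The [] unpacks the array and -r drops the JSON quotes.
list_exports() {
  claude -p "Extract the exported function names from $1" \
    --output-format json \
    --json-schema "$SCHEMA" \
    | jq -r '.structured_output.functions[]'
}

# Hypothetical helper: print each export ($1 = source file) that never
# appears as a whole word anywhere under the test directory ($2).
find_untested() {
  list_exports "$1" | while IFS= read -r name; do
    grep -rqwF -- "$name" "$2" || printf '%s\n' "$name"
  done
}
```

Try find_untested src/core/style.js tests, swapping in your own test directory. Claude does the fuzzy part (reading the code), and ordinary shell tools do the rest.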

Multi-step automation with sessions

For work that happens across multiple steps, you don't have to cram everything into one command. Capture the session's ID from the JSON output and resume it later:

claude --resume "$(jq -r .session_id /tmp/plan.json)"

One script kicks off the work. Another resumes it later with full context. This is handy when the first pass produces a plan and a second pass carries it out.
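
Here's a minimal sketch of that plan-then-execute split. The function names and prompts are hypothetical, and letting the second pass use Read and Edit through --allowedTools is an assumption about what your task needs.

```bash
PLAN_FILE="${PLAN_FILE:-/tmp/plan.json}"

# Pass one (hypothetical helper): ask for a plan and save the JSON response.
make_plan() {
  claude -p "Plan this task without editing any files: $1" \
    --output-format json > "$PLAN_FILE"
}

# Pass two (hypothetical helper): resume the same session and act on the plan.
run_plan() {
  local session_id
  # -e makes jq exit nonzero when session_id is missing or null.
  session_id=$(jq -er .session_id "$PLAN_FILE") || return 1

  # Assumption: reading and editing files is all the plan requires.
  claude -p "Carry out the plan" \
    --resume "$session_id" \
    --allowedTools "Read,Edit"
}
```

The gap between make_plan and run_plan is a natural spot for a review step: read the plan, and only call run_plan if you like it.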

Consistent runs for CI

When CI needs the same setup on every machine, use bare mode.

The --bare flag skips auto-discovery of hooks, skills, plugins, MCP servers, and the CLAUDE.md file. You get Claude with the Bash, file read, and file edit tools, plus whatever you pass in with a flag like --settings or --mcp-config. So every machine starts from the same setup, and startup is faster. Bare mode doesn't use your subscription login, so set ANTHROPIC_API_KEY first.
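
Put together, a CI step might look like this sketch. The ci_review name, the prompt, and the ci/claude-settings.json path are all hypothetical.

```bash
# Hypothetical CI step: review this branch's changes against a base ref ($1).
ci_review() {
  # Bare mode doesn't use a subscription login, so fail early without a key.
  if [ -z "${ANTHROPIC_API_KEY:-}" ]; then
    echo "ANTHROPIC_API_KEY is not set" >&2
    return 1
  fi

  # Three dots diff HEAD against the point where it branched from the base.
  # Assumption: ci/claude-settings.json is a settings file in your repo.
  git diff "$1...HEAD" \
    | claude --bare -p "review this diff for bugs" \
        --settings ci/claude-settings.json \
        --output-format json
}
```

Because the settings file is checked in and passed explicitly, the configuration comes from the repo and not from whatever happens to be on the runner.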

The Agent SDK: Claude Code inside your own app

The last stop on the spectrum is the Agent SDK, a library that embeds Claude Code inside your own TypeScript or Python application.

Both languages expose a query function and the same primitives as the CLI. You pass a prompt plus options such as:

  • allowedTools (allowed_tools in Python), to control what Claude can do,
  • a system prompt,
  • and a permission mode.

Then you iterate over the messages Claude streams back and handle them however your app needs. It's the same engine as the CLI, just callable from inside your product.
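
Since the primitives match, you can get a feel for that loop from the CLI before writing any SDK code. This sketch is the CLI counterpart, not the SDK itself: it sets the same three options and handles one streamed message at a time. The stream_review name, tool list, and prompt text are hypothetical, and the type and result fields are assumptions about the message shape.

```bash
# Hypothetical helper: run a prompt ($1) and handle each streamed message.
# The first three flags mirror the SDK options: allowed tools,
# system prompt, and permission mode.
stream_review() {
  # stream-json emits one JSON object per line.
  # Assumption: each has a "type", and the "result" message carries the answer.
  claude -p "$1" \
    --allowedTools "Read,Grep" \
    --append-system-prompt "You are a careful code reviewer." \
    --permission-mode default \
    --output-format stream-json --verbose \
    | jq -r 'if .type == "result" then "result: \(.result)" else .type end'
}
```

In an SDK app, the jq filter becomes the body of your loop: check each message's type, then log it, render it, or store it.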

Which one should you reach for?

Here's the quick decision guide:

  • Cloud scheduled tasks are the default for repeat work. They run on Anthropic's infrastructure with nothing for you to host.
  • Headless mode with -p is for when the job needs your own environment, or you want to pipe data through a script.
  • --bare is for when CI needs the same setup on every machine.
  • The Agent SDK is for when the work belongs inside your own product.

Start with cloud scheduled tasks. Drop down the spectrum only when the job needs the extra control.