Steering long sessions

Lesson 16 min

Prompting Claude to knock out a quick task is easy. You ask, it works, you check the result. But long tasks are a different game. Refactoring across a dozen files or building out a new feature can take hours. And the more you have to steer Claude along the way, the longer it drags on.

The good news is that you have a lot of tools to help Claude during these long sessions. It really comes down to two habits: scope the work before Claude starts, and steer it while it runs. Let's walk through both.

Scope the work first with plan mode

Before Claude writes a single line, get it to lay out a plan. In plan mode, Claude is told to do its research without editing your source files. It reads the code, figures out what needs to change, and hands you a plan to review.
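
If you scope work this way often, it helps to start the session already in plan mode. Here's a minimal sketch, assuming your version of the CLI accepts --permission-mode plan and an initial prompt as an argument (check claude --help). The plan_session name and the sample task are made up for illustration.

```shell
# Hypothetical helper: start Claude in plan mode with an opening request.
# Assumption: the CLI supports "--permission-mode plan" and a prompt argument.
plan_session() {
  claude --permission-mode plan "$1"
}

# Example call with a hypothetical task:
# plan_session "Plan the billing refactor and list every file you would change"
```

Asking for specifics, like the list of files to change, tends to give you a plan that's easier to check.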

When you get that plan, actually read it. Don't skim it. The more thorough the plan, the fewer surprises you'll hit once Claude starts executing. If something's off or missing, just ask Claude to add it where you want. Iterating on a plan is much faster than letting Claude run and hoping for the best, then cleaning up the mess.

Steer while Claude works

Once Claude is running, you have a few ways to keep it pointed in the right direction. The first is compaction.

Compact

Compact summarizes your conversation, uses that summary as the new context, and drops the old messages from it. This frees up your context window so Claude can keep going. The risk is that the summary leaves out something important, and Claude drifts off course.

So don't just run /compact on its own. Add instructions after the command to tell Claude how to summarize. For example, if you finished debugging a while back and now you only care about the --version flag you're implementing, say so:

/compact Focus on the --version flag implementation

Anything you write after the command shapes what the summary keeps. That's your steering wheel for context.

Rewind

When Claude heads down the wrong path, you don't have to prompt your way back out. Rewind takes you back to an earlier checkpoint, and every prompt you send creates one. To open the menu, double-tap Escape on an empty prompt.

From the rewind menu you get a few options:

  • Restore code and conversation - roll back both together.
  • Restore conversation - roll back just the chat.
  • Restore code - roll back just the files.
  • Summarize from here - summarizes everything after the checkpoint. Great if you had a side conversation and just want to free up some space.
  • Summarize up to here - summarizes everything before the checkpoint. Great when you had a long setup phase you want to compress, but you want to keep the implementation parts intact.
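
The two summarize options are easy to mix up, so here's a toy model of which side of the checkpoint each one compresses. It isn't how Claude does it: the transcript is a made-up file with one message per line, the "summary" is just a message count, and the function names are hypothetical. It also assumes the checkpoint message itself belongs to the "from here" side.

```shell
# Stand-in for a real summary: collapse stdin to a one-line message count.
summarize() {
  printf '[summary of %s messages]\n' "$(wc -l | tr -d ' ')"
}

# Usage: from_here FILE CHECKPOINT_LINE (checkpoint line must be 2 or more).
# Keeps the earlier messages, compresses the checkpoint and everything after.
# Assumption: the checkpoint message falls on the "from here" side.
from_here() {
  head -n "$(($2 - 1))" "$1"
  tail -n "+$2" "$1" | summarize
}

# Usage: up_to_here FILE CHECKPOINT_LINE
# Compresses the earlier messages, keeps the checkpoint and everything after.
up_to_here() {
  head -n "$(($2 - 1))" "$1" | summarize
  tail -n "+$2" "$1"
}

# Hypothetical five-message transcript.
transcript=$(mktemp)
printf '%s\n' "setup 1" "setup 2" "impl 1" "impl 2" "impl 3" > "$transcript"

from_here "$transcript" 3   # setup 1, setup 2, [summary of 3 messages]
up_to_here "$transcript" 3  # [summary of 2 messages], impl 1, impl 2, impl 3
```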

Let Claude run more autonomously

Everything so far assumes you're hands-on, watching and correcting. If you want something more autonomous, there are two more tools: goal and loop.

Goal

Goal sets a completion condition. You describe what "done" looks like, and Claude keeps working across turns until a fast evaluator confirms that condition is met. Claude won't just stop the first time it thinks it's finished.

For example:

/goal all tests in src/billing pass, and the type checker reports zero errors

To cancel it, run /goal clear. One important constraint: the evaluator only reads the transcript. So your condition has to be checkable from the output Claude actually produces, like the results of a test run.
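
Some tools print nothing when they succeed, which leaves the evaluator little to read. One way around that is to wrap each check so it always prints a verdict. This is a minimal sketch: the check helper is hypothetical, and true and false stand in for your real test and type-check commands.

```shell
# Hypothetical helper. Usage: check LABEL COMMAND [ARGS...]
# Runs the command, lets its output through, then prints an explicit verdict.
check() {
  label=$1
  shift
  if "$@"; then
    echo "PASS: $label"
  else
    echo "FAIL: $label (exit $?)"
  fi
}

# "true" and "false" are placeholders for your project's real commands.
check "billing tests" true   # PASS: billing tests
check "type checker" false   # FAIL: type checker (exit 1)
```

With output like that in the transcript, your goal can simply ask for a PASS line from every check.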

Loop

Loop runs a prompt on an interval between turns, either fixed or self-paced. Use it to poll something external, like a CI run or a deploy, and act when the state changes.
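
Acting on a change means remembering what the state was last time. Here's one way a loop's prompt could do that, sketched as a small helper Claude might call on each run. The report_change name, the state file, and the status values are all assumptions; in practice the status would come from your CI or deploy tooling.

```shell
# Hypothetical helper. Usage: report_change STATE_FILE CURRENT_STATUS
# Compares the status to the last saved one and saves it when it differs.
report_change() {
  previous=$(cat "$1" 2>/dev/null || true)
  if [ "$2" = "$previous" ]; then
    echo "unchanged: $2"
  else
    echo "changed: ${previous:-none} -> $2"
    printf '%s\n' "$2" > "$1"
  fi
}

# Simulate three polls with made-up statuses.
state_file=$(mktemp)
report_change "$state_file" running  # changed: none -> running
report_change "$state_file" running  # unchanged: running
report_change "$state_file" passed   # changed: running -> passed
```

For a real loop, point it at a fixed path instead of a fresh temp file so the state survives between runs, and tell Claude to act only when it sees "changed".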

To stop a self-paced loop while it waits for its next run, press Escape. A loop on a fixed interval keeps running until you ask Claude to cancel it or seven days pass.

Run parallel work with worktrees

The steering metaphor so far assumes one steering wheel in one car. Running multiple agents on the same codebase puts two steering wheels in that car, and that's unsafe: two Claude sessions editing the same files will overwrite and conflict with each other's changes.

That's where worktrees come in. Instead of sessions stepping on each other, each one gets its own independent file tree. Start a session in a new worktree by giving the worktree a name:

claude --worktree feature-auth

Because each agent has its own tree, agents can't clobber each other's changes. When a session exits, a clean worktree is removed automatically. If you named the session, Claude asks you before removing it.
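
You can see that isolation with plain git, no Claude involved. This sketch assumes Claude's worktrees behave like ordinary git worktrees; it doesn't reproduce the paths or branch names Claude picks. The throwaway repo, auth.txt, and the commit identity are made up for the demo.

```shell
# Create a throwaway repo with one committed file (all names hypothetical).
repo=$(mktemp -d)/demo
git init -q "$repo"
cd "$repo"
echo "v1" > auth.txt
git add auth.txt
git -c user.name=demo -c user.email=demo@example.com commit -q -m "initial commit"

# Add a second working tree on its own branch, next to the first one.
git worktree add -q -b feature-auth ../feature-auth

# Edit the file in the new tree only.
echo "v2" > ../feature-auth/auth.txt

cat auth.txt                  # v1
cat ../feature-auth/auth.txt  # v2
```

Both trees share one repository history, so you bring the work back together with a normal merge.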

There's one helpful file to know about. A .worktreeinclude file at the repo root lists git-ignored files to copy into each worktree. This is useful for things like an environment variable file or a local config that you need in every worktree but don't want to commit to version control.
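
As a rough example, you could create that file from the repo root like this. It assumes one entry per line, and both paths are hypothetical, so swap in your own git-ignored files.

```shell
# Run from the repo root. Assumption: one entry per line.
# Both paths are hypothetical examples of git-ignored local files.
cat > .worktreeinclude <<'EOF'
.env
config/local.json
EOF
```

To confirm a path really is git-ignored, run git check-ignore on it, for example git check-ignore .env. Git prints the path back if it's ignored.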

Putting it together

Handling long Claude Code sessions comes down to a handful of habits:

  1. Scope your work first, then steer.
  2. Direct your compaction so the summary keeps what matters.
  3. Use the rewind menu to course-correct when Claude drifts.
  4. Set a goal when you can describe "done" better than you can describe the steps.
  5. Run parallel work in worktrees.

Do that, and you can trust a long run without babysitting every step of it.